Building your first managed agent

Lesson 12 · 8 min

If you've built an agent loop by hand, you know the drill: a while loop, a switch on the stop reason, and code to execute each tool call. That works, and for a lot of features it's the right shape. But sometimes that loop has to run for a long time (minutes, maybe even hours) across many tools, with state to keep, files to write, and work to resume after a network hiccup. At that point, you don't want to run the loop on your server. You want to delegate it. That's what managed agents are for.

What is a managed agent?

A managed agent is an agent loop that runs on Anthropic's infrastructure instead of yours. You describe the agent once, you give it an environment to work in, and you start a session. Anthropic runs the loop, and you just stream the events back out as it works.

Managed agents are enabled by default for every API account — no special access needed.

The four primitives

There are four primitives, and they come in order:

  1. Agent: the persona, made up of a model, a system prompt, and a toolset. It's reusable across many runs.
  2. Environment: where the agent runs, including whether it's cloud or self-hosted and how networking is configured.
  3. Session: a single run of an agent inside a specific environment. The session is the unit of work.
  4. Events: the messages flowing in and out, including the agent's actions, tool calls, results, and replies.

Here's how the pieces fit together: your app talks to a session, the session drives work inside the environment, and everything that happens flows back out through the event stream:

[Figure: architecture diagram showing an agent connected to a Session, which drives an Environment, with results flowing back through an Event Stream to your app]

Notice the shift here: you're not running a while loop. You're sending events and reading events.
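
For contrast, here's a rough sketch of the kind of hand-written loop you're handing off. The names call_model and tools are hypothetical stand-ins for your own model request and tool table, and the sketch assumes replies are plain dicts shaped like Messages API responses (a stop_reason plus a list of content blocks).

```python
from typing import Any, Callable


def run_manual_loop(
    call_model: Callable[[list], dict],    # hypothetical: makes one model request
    tools: dict[str, Callable[..., Any]],  # hypothetical: tool name -> function
    prompt: str,
) -> str:
    messages = [{"role": "user", "content": prompt}]
    while True:
        reply = call_model(messages)
        messages.append({"role": "assistant", "content": reply["content"]})

        # The stop reason switch: anything other than tool_use ends the loop
        if reply["stop_reason"] != "tool_use":
            return "".join(
                block["text"] for block in reply["content"] if block["type"] == "text"
            )

        # Execute each requested tool ourselves and send the results back
        results = [
            {
                "type": "tool_result",
                "tool_use_id": block["id"],
                "content": str(tools[block["name"]](**block["input"])),
            }
            for block in reply["content"]
            if block["type"] == "tool_use"
        ]
        messages.append({"role": "user", "content": results})
```

The messages list lives in your process, so a crash or dropped connection mid-loop is yours to recover from.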

The smallest possible managed agent

Let's build the smallest managed agent that does something useful: create a file in the temp directory, count its lines, and report back.

For tools, we'll use the agent toolset: Anthropic's bundled file, bash, and web tools. They cover everything this task needs, so we don't have to define any tools ourselves.

Step 1: Create the agent

First, we create the agent. The single entry in the tools array is the bundled agent toolset:

python
import anthropic

# Reads the API key from the ANTHROPIC_API_KEY environment variable
client = anthropic.Anthropic()

agent = client.beta.agents.create(
    name="Line Counter",
    model="claude-opus-5",
    system="You are a helpful agent that completes small file tasks.",
    tools=[
        # The bundled file, bash, and web tools, enabled by default
        {"type": "agent_toolset_20260401", "default_config": {"enabled": True}}
    ],
)

Remember: the agent is reusable. Create it once and run it across many sessions.

Step 2: Create the environment

Next, the environment. It defines the sandbox your agent runs in: cloud, with limited networking. With limited, the sandbox and the web tools reach only the hosts you list in allowed_hosts. This task needs no network, so we list none. Use unrestricted only when the agent must reach sites you can't list in advance. Each session gets its own sandbox, and that's where the file gets written:

python
environment = client.beta.environments.create(
    name="line-counter-env",
    config={
        "type": "cloud",
        "networking": {"type": "limited"},  # no allowed_hosts: this task needs no network
    },
)
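
If a later task does need a specific site, you'd list it rather than switch to unrestricted. Here's a minimal sketch: cloud_config is a hypothetical helper, the hostname is a placeholder, and it assumes allowed_hosts is a list of hostnames that sits next to type inside the networking block.

```python
from typing import Iterable


def cloud_config(allowed_hosts: Iterable[str] = ()) -> dict:
    """Hypothetical helper: build a cloud config with limited networking."""
    networking = {"type": "limited"}
    hosts = list(allowed_hosts)
    if hosts:
        # Assumption: allowed_hosts is a list of hostnames under "networking"
        networking["allowed_hosts"] = hosts
    return {"type": "cloud", "networking": networking}


offline = cloud_config()                        # same config as the line counter
docs_only = cloud_config(["docs.example.com"])  # placeholder hostname
```

Either dict could then be passed as the config argument when you create the environment. Hard-coding limited keeps the narrower setting as the default.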

Step 3: Create the session

Then we create a session with our agent and environment, plus an optional title. The session is the unit of work:

python
session = client.beta.sessions.create(
    agent=agent.id,
    environment_id=environment.id,
    title="Count lines demo",
)
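
Since the agent is reusable, starting more runs only takes more sessions. A small sketch, where start_sessions is a hypothetical helper wrapped around the same create call:

```python
def start_sessions(client, agent_id: str, environment_id: str, titles: list[str]) -> list:
    """Hypothetical helper: start one session per title, all sharing one agent."""
    return [
        client.beta.sessions.create(
            agent=agent_id,                 # same agent every time
            environment_id=environment_id,  # same environment definition
            title=title,
        )
        for title in titles
    ]
```

Calling start_sessions(client, agent.id, environment.id, ["Run A", "Run B"]) would give you two sessions with the same persona, each in its own sandbox.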

Step 4: Open the stream, then send the kickoff

Now we open the event stream, and the order matters. The stream only delivers events that occur after it opens, so always open it before sending the kickoff message. With the stream live, we send the user message to the session:

python
with client.beta.sessions.events.stream(session_id=session.id) as stream:
    # Stream is open — now send the kickoff
    client.beta.sessions.events.send(
        session_id=session.id,
        events=[
            {
                "type": "user.message",
                "content": [
                    {
                        "type": "text",
                        "text": "Create a file in the temp directory, "
                                "count its lines, and report back.",
                    }
                ],
            }
        ],
    )

Notice that the parameter is events, plural: even a single message goes in as a list. Events are how everything flows in this API.
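
To see why the stream has to open first, here's a toy model with no SDK involved. ToySession is entirely hypothetical: it uses plain lists as streams and assumes the agent replies instantly, which exaggerates the race so it's easy to spot.

```python
class ToySession:
    """Hypothetical stand-in: a stream receives only events emitted after it opens."""

    def __init__(self) -> None:
        self._streams: list[list[str]] = []

    def open_stream(self) -> list[str]:
        stream: list[str] = []
        self._streams.append(stream)
        return stream

    def send_kickoff(self) -> None:
        # Assumption: the agent responds and goes idle immediately
        for event_type in ("agent.tool_use", "agent.message", "session.status_idle"):
            for stream in self._streams:  # only streams that are already open
                stream.append(event_type)


toy = ToySession()
early = toy.open_stream()  # opened before the kickoff: receives all three events
toy.send_kickoff()
late = toy.open_stream()   # opened after the kickoff: receives nothing
```

A real agent takes longer, so a late stream might miss only the first few events. If it misses the idle event too, a loop waiting for that event would have nothing to stop on.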

Step 5: Consume the stream

Finally, we consume the stream, still inside the with block from step 4. There are three event types that matter for this demo:

  • agent.message: Claude's text
  • agent.tool_use: which tool Claude picked
  • session.status_idle: the agent has stopped and is waiting for input

This demo stops at the first idle event. In your own app, check event.stop_reason.type before you treat the work as done: end_turn means the agent finished its turn or you interrupted it, and requires_action means a tool call needs an answer from you.

python
    # Still inside the with block from step 4
    for event in stream:
        if event.type == "agent.message":
            # Print only the text blocks of the message
            for block in event.content:
                if block.type == "text":
                    print(block.text, end="", flush=True)
        elif event.type == "agent.tool_use":
            print(f"\n[tool] {event.name}")
        elif event.type == "session.status_idle":
            # Demo shortcut: treat the first idle event as done
            print("\n--- Agent done ---")
            break

Run it, and you'll see the agent reasoning out loud: its text, the tools it picks, and a final answer. All of it runs inside Anthropic's container, not yours:

[Figure: terminal output of the managed agent run. Agent, environment, and session IDs are created, then the event stream shows the agent writing the file, running its tools, and reporting that the file contains 3 lines]
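
The demo breaks on the first idle event, but your own app should look at the stop reason first. One way that check could look is sketched here. The names read_until_done and answer_pending_call are hypothetical, and the sketch assumes the same stream keeps delivering events after you answer a pending tool call.

```python
from typing import Callable, Iterable, Optional


def read_until_done(
    stream: Iterable,
    answer_pending_call: Callable[[object], None],  # hypothetical: sends your reply
) -> Optional[str]:
    """Return the stop reason that ended the run, or None if the stream closed first."""
    for event in stream:
        if event.type != "session.status_idle":
            continue  # handle agent.message and agent.tool_use here as needed

        reason = event.stop_reason.type
        if reason == "requires_action":
            # Not done: a tool call is waiting on us, so answer it and keep reading.
            # Assumption: the stream stays open after this idle event.
            answer_pending_call(event)
            continue

        # end_turn (finished or interrupted), or a reason this sketch doesn't handle
        return reason
    return None
```

Returning the reason instead of a boolean lets the caller treat end_turn, an unfamiliar value, and a dropped stream differently.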

The trade

Usually, building an agent means running your own loop and controlling every step. With managed agents, you delegate the loop, the sandbox, and the resumability, and you consume the event stream as it comes in. The session's event history is stored on the server, so if your connection drops, open a new stream, list the past events to see what you missed, and skip any live event the list already returned. See "Reconnect without missing events" for the code.
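
The skipping step comes down to deduplication. A minimal sketch, assuming each event carries a unique id attribute: resume is a hypothetical helper, history is the list of past events, and live is the new stream, opened before you fetched that list.

```python
from itertools import chain
from typing import Iterable, Iterator


def resume(history: Iterable, live: Iterable, seen_ids: set[str]) -> Iterator:
    """Hypothetical helper: yield each event once across a reconnect.

    seen_ids holds the ids handled before the drop and is updated in place.
    """
    # Replay the stored history first, then continue with the live stream
    for event in chain(history, live):
        if event.id in seen_ids:  # assumption: events expose a unique id
            continue
        seen_ids.add(event.id)
        yield event
```

Opening the stream before listing means the two sources can overlap instead of leaving a gap, and the set removes the overlap.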

In a production app, this is the shape for long-running, file-touching, "go organize this for me" tasks. Picture a file share cleanup: a managed agent reads a spec for the target directory structure, walks the messy incoming folder, moves files into the right project folders, archives duplicates and zero-byte garbage, and flags anything it can't confidently place. All of that happens in one session that can run for minutes against thousands of files. Here's what that looks like in a real app, a file share cleanup dashboard that streams the agent's activity live as it sorts, archives, and flags files:

[Figure: a file share cleanup web app powered by a managed agent, showing the folder tree being organized alongside a live activity feed of the agent's events as it moves and archives files]
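
A job like this can start with the same user.message event shape as step 4, just with a longer brief. This is only a sketch, not the dashboard's code: cleanup_kickoff, the folder path, and the spec format are all made up, and it assumes the files are already reachable from the session's sandbox.

```python
import json


def cleanup_kickoff(incoming_dir: str, spec: dict[str, list[str]]) -> dict:
    """Hypothetical helper: build the kickoff event for a cleanup session."""
    brief = (
        f"Walk {incoming_dir} and move each file into the project folder "
        f"that matches this spec:\n{json.dumps(spec, indent=2)}\n"
        "Archive duplicates and zero-byte files. "
        "Flag anything you can't confidently place."
    )
    # Same event shape as the line counter's kickoff
    return {"type": "user.message", "content": [{"type": "text", "text": brief}]}


# Hypothetical path and spec format: folder name -> filename patterns
kickoff = cleanup_kickoff("/data/incoming", {"invoices": ["*.pdf"], "photos": ["*.jpg"]})
```

You'd pass events=[kickoff] to the send call once the stream is open.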

Recap

  • Managed agents are the agent loop, run for you — on Anthropic's infrastructure instead of your server.
  • The flow is: create an agent, create an environment, create a session, send events in, and stream events out.
  • The agent (model, system prompt, toolset) is reusable across runs; the session is a single run; events are how everything flows.
  • Open the event stream before sending your kickoff message — it only delivers events that occur after it opens.
  • Watch for three events: agent.message (text), agent.tool_use (tool picks), and session.status_idle (stopped and waiting for input, with stop_reason.type saying why).
  • Reach for managed agents when the loop would run too long, do too much, or need to survive a hiccup. Reach for a manual loop when you want full control.