Built-in tools

You can build your own custom tools, but some capabilities are common enough that Anthropic ships them pre-built. For the ones Anthropic hosts, you don't write the code and you don't run the sandbox. You just declare the tool, and Anthropic runs it.

Server tools: declared by you, run by Anthropic

Anthropic provides server tools that run on their infrastructure. You don't execute these — Anthropic does. That means you don't need an agent loop for these calls. Claude calls the tools on its own, and the result comes back inside the same response.

The main ones are:

  • Web search: searches the internet and returns results with citations
  • Code execution: writes and runs code (Python and shell commands) in a sandbox
  • Web fetch: retrieves the full content of a URL
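
To see what "just declare it" means, here's a minimal sketch that puts server tool declarations next to a custom one. get_weather is a hypothetical custom tool.

```python
# Server tools: a versioned type plus a name. No schema, no implementation.
WEB_SEARCH = {"type": "web_search_20260209", "name": "web_search"}
CODE_EXECUTION = {"type": "code_execution_20260120", "name": "code_execution"}
WEB_FETCH = {"type": "web_fetch_20260318", "name": "web_fetch"}

# Hypothetical custom tool: you write the schema and the code behind it.
GET_WEATHER = {
    "name": "get_weather",
    "description": "Get the current weather for a city.",
    "input_schema": {
        "type": "object",
        "properties": {"city": {"type": "string"}},
        "required": ["city"],
    },
}

# Both kinds go in the same tools array.
tools = [WEB_SEARCH, GET_WEATHER]
print([tool["name"] for tool in tools])  # ['web_search', 'get_weather']
```

The server tool entries are two keys each, because Anthropic already owns both the schema and the implementation.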

Two server tools in one file

Let's try two of them in one file: two messages.create calls, one with web search and one with code execution.

python
import anthropic

client = anthropic.Anthropic()

# Call 1: web search — Anthropic runs the search server-side
search_response = client.messages.create(
    model="claude-opus-5",
    max_tokens=1024,
    tools=[{"type": "web_search_20260209", "name": "web_search"}],
    messages=[
        {"role": "user", "content": "What is Anthropic's latest model release? Answer in one sentence."}
    ],
)

for block in search_response.content:
    if block.type == "server_tool_use":
        print(f"Tool call: {block.name} — {block.input}")
    elif block.type == "text":
        print(block.text)

# Call 2: code execution — Claude writes and runs Python in a sandbox
code_response = client.messages.create(
    model="claude-opus-5",
    max_tokens=1024,
    tools=[{"type": "code_execution_20260120", "name": "code_execution"}],
    messages=[
        {"role": "user", "content": "Calculate the mean and standard deviation of [1, 2, 3, 4, 5, 6, 7, 8, 9, 10]"}
    ],
)

for block in code_response.content:
    if block.type == "server_tool_use":
        print(f"Tool call: {block.name} — {block.input}")
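    elif block.type == "bash_code_execution_tool_result":
        # The content is either a result (with stdout) or an error (without it)
        if block.content.type == "bash_code_execution_result":
            print(f"stdout: {block.content.stdout}")
        else:
            print(f"error: {block.content.error_code}")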
    elif block.type == "text":
        print(block.text)

Two things to notice:

  1. There's no agent loop here. We don't switch on stop_reason. We don't push tool results back. Anthropic runs the tool server-side, and the response already contains the result.
  2. The response has new block types: a server_tool_use block for the tool call and a tool result block for the output (web_search_tool_result or bash_code_execution_tool_result), alongside the regular text blocks.
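
There is one case where stop_reason still matters: a long-running server tool turn can come back with stop_reason set to "pause_turn". You don't execute anything; you send the partial assistant content back so Claude can continue. A minimal sketch, assuming a hypothetical run_until_done helper, an arbitrary cap on resumes, and a fake client standing in for anthropic.Anthropic() so it runs offline:

```python
from types import SimpleNamespace


def run_until_done(client, request, max_resumes=3):
    """Hypothetical helper: resume paused turns and return all content blocks."""
    response = client.messages.create(**request)
    blocks = list(response.content)
    # Assumption: max_resumes is an arbitrary cap that keeps the loop bounded.
    for _ in range(max_resumes):
        if response.stop_reason != "pause_turn":
            break
        # Resend the original messages plus everything Claude has produced so far.
        messages = request["messages"] + [{"role": "assistant", "content": list(blocks)}]
        response = client.messages.create(**{**request, "messages": messages})
        blocks.extend(response.content)
    return blocks


class FakeMessages:
    """Hypothetical stand-in that replays scripted responses in order."""

    def __init__(self, responses):
        self.responses = list(responses)
        self.calls = []

    def create(self, **kwargs):
        self.calls.append(kwargs)
        return self.responses.pop(0)


fake = FakeMessages([
    SimpleNamespace(stop_reason="pause_turn", content=[SimpleNamespace(type="server_tool_use")]),
    SimpleNamespace(stop_reason="end_turn", content=[SimpleNamespace(type="text")]),
])
request = {"messages": [{"role": "user", "content": "Research this topic."}]}
blocks = run_until_done(SimpleNamespace(messages=fake), request)
print([block.type for block in blocks])  # ['server_tool_use', 'text']
```

This still isn't an agent loop: no tool runs on your side and no tool results are pushed back.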

Running it

For web search, you'll see Claude's tool call printed, then a one-sentence answer about the latest model release with the search citations folded in.
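
To list the sources themselves, read the citations field on each text block. A minimal sketch, assuming a hypothetical collect_sources helper and placeholder blocks in place of a real search_response.content:

```python
from types import SimpleNamespace


def collect_sources(content):
    """Hypothetical helper: return the joined answer and a {url: title} map."""
    answer, sources = [], {}
    for block in content:
        if block.type != "text":
            continue
        answer.append(block.text)
        # citations is None when a text block cites nothing.
        for citation in block.citations or []:
            if citation.type == "web_search_result_location":
                sources.setdefault(citation.url, citation.title)
    return "".join(answer), sources


# Placeholder data shaped like a response; not real search output.
citation = SimpleNamespace(
    type="web_search_result_location",
    url="https://example.com/news",
    title="Example article",
)
content = [
    SimpleNamespace(type="server_tool_use"),
    SimpleNamespace(type="text", text="According to the article, ", citations=None),
    SimpleNamespace(type="text", text="the release shipped.", citations=[citation]),
]

answer, sources = collect_sources(content)
print(answer)   # According to the article, the release shipped.
print(sources)  # {'https://example.com/news': 'Example article'}
```

A cited answer can be split across several text blocks, which is why the helper joins them before printing.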

For code execution, you'll see the actual Python Claude wrote, the stdout from the sandbox running it, and a final text answer.

We didn't have to spin up a search crawler. We didn't run a Python sandbox. We declared two tools and got both for free.

The other category: client tools

Not every built-in tool runs on Anthropic's side. Client tools run where your code runs. Anthropic publishes their schemas and trains Claude on them, so you don't have to define the schema yourself. Two examples:

  • Memory: Claude reads and writes memory across sessions
  • Bash: a persistent bash shell so Claude can execute commands

They follow the same flow as a custom tool (Claude returns a tool_use block, and you send back a tool_result), but the schema is built into Claude. Your code still runs them: for memory, four of the SDKs ship a helper that handles Claude's memory calls against storage you provide, and for bash, your application runs the shell itself.
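
Here's a minimal sketch of your side of the bash tool, assuming bash is installed locally and that Claude's input carries either a command or a restart flag. BashSession and handle_bash are hypothetical names, the tool calls are placeholders, and the end-of-output marker is just one simple way to keep a shell alive between calls.

```python
import subprocess
import uuid


class BashSession:
    """Hypothetical persistent shell: state survives between commands."""

    def __init__(self):
        self.proc = subprocess.Popen(
            ["bash"],
            stdin=subprocess.PIPE,
            stdout=subprocess.PIPE,
            stderr=subprocess.STDOUT,
            text=True,
        )

    def run(self, command):
        # Echo a unique marker so we know where this command's output ends.
        marker = uuid.uuid4().hex
        self.proc.stdin.write(f"{command}\necho {marker}\n")
        self.proc.stdin.flush()
        output = []
        for line in iter(self.proc.stdout.readline, ""):
            stripped = line.rstrip("\n")
            if stripped.endswith(marker):
                output.append(stripped[: -len(marker)])
                break
            output.append(line)
        return "".join(output)

    def close(self):
        self.proc.stdin.close()
        self.proc.wait()
        self.proc.stdout.close()


def handle_bash(session, tool_use):
    """Hypothetical handler: return (session, tool_result) for one tool_use block."""
    # Assumption: input holds either {"restart": True} or {"command": "..."}.
    if tool_use["input"].get("restart"):
        session.close()
        session, text = BashSession(), "Shell restarted."
    else:
        text = session.run(tool_use["input"]["command"]) or "(no output)"
    return session, {"type": "tool_result", "tool_use_id": tool_use["id"], "content": text}


# Placeholder tool calls, not real model output.
session = BashSession()
session, first = handle_bash(session, {"id": "t1", "input": {"command": "export GREETING=hello"}})
session, second = handle_bash(session, {"id": "t2", "input": {"command": "echo $GREETING"}})
session.close()
print(second["content"].strip())  # hello
```

The variable set in the first call is still there in the second, which is what "persistent" buys you. This sketch has no timeouts or isolation, so run anything like it inside a container.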

Why this matters in production

In a production app, server tools are the shortest path to features that would otherwise take weeks to build. For example, web search can power a fact-check endpoint that checks the numeric and regulatory claims in a draft against the live web.

One reminder, though: a claim that matches something on the internet isn't necessarily true. Always double-check Claude's work.
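
The numeric half of that fact-check endpoint could start from a sketch like this one. It assumes a naive rule (any sentence containing a digit is a numeric claim), and the helper names, prompt wording, and draft text are all hypothetical.

```python
import re


def numeric_claims(draft):
    """Hypothetical helper: return the sentences that contain a digit."""
    # Assumption: sentences end in ., ! or ? followed by whitespace.
    sentences = re.split(r"(?<=[.!?])\s+", draft.strip())
    return [s for s in sentences if re.search(r"\d", s)]


def fact_check_request(claim):
    """Hypothetical helper: build arguments for client.messages.create(**request)."""
    return {
        "model": "claude-opus-5",
        "max_tokens": 1024,
        "tools": [{"type": "web_search_20260209", "name": "web_search"}],
        "messages": [{
            "role": "user",
            # Assumption: illustrative prompt wording.
            "content": f"Check this claim against the web and cite your sources: {claim}",
        }],
    }


# Placeholder draft with made-up figures.
draft = "Customers love the product. Revenue grew 12% last year. Filings are due in 30 days."
claims = numeric_claims(draft)
requests = [fact_check_request(claim) for claim in claims]
print(claims)  # ['Revenue grew 12% last year.', 'Filings are due in 30 days.']
```

One request per claim keeps each verdict tied to its own sources, which makes the human review step easier.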

Recap

  • Server tools — web search, code execution, web fetch — are declared in your tools array. Anthropic runs them.
  • You get the result in the same response, with no agent loop required. Look for server_tool_use and tool result blocks alongside the regular text blocks.
  • Client tools like memory and bash run where your code runs. The schema is built into Claude, four of the SDKs ship a helper for memory, and for bash, your code runs the shell.
  • The "hosted by Anthropic" idea scales all the way up: managed agents apply it to the entire agent, not just one tool.