Choosing the right model

Lesson 3 · 5 min

You're shipping an app with Claude. Which model do you pick? Default to the smartest one, and your API bill will surprise you. Pick the cheapest one, and the output might not hold up. Each model trades off intelligence, speed, and price differently, so your choice affects both quality and cost.

The model tiers

Anthropic currently offers four model tiers, and you choose between them with the model parameter in your API call.

  • Claude Fable is our most capable model yet: a new tier that sits above Opus, built for your toughest challenges. It costs more than Opus, so reserve it for work where the extra capability is worth paying for. The current Fable model is Claude Fable 5.1 (claude-fable-5-1).
  • Claude Opus is the most capable of the three core model families (Opus, Sonnet, and Haiku), but also the slowest and most expensive of the three. Use it for deep reasoning, complex analysis, multi-step coding, and nuanced writing. The current Opus model is Claude Opus 5 (claude-opus-5).
  • Claude Haiku is the fastest and cheapest tier, optimized for efficiency rather than maximum intelligence. Use it for high-volume, low-complexity work like classification, extraction, and routing. The current Haiku model is Claude Haiku 4.5 (claude-haiku-4-5).
  • Claude Sonnet sits in the sweet spot: a balanced combination of intelligence, speed, and cost that works well for most production work. The current Sonnet model is Claude Sonnet 5 (claude-sonnet-5).
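
Here's a minimal sketch of what "choosing with the model parameter" can look like in code. The model IDs come from the list above. The MODELS table, the build_request helper, and the sample prompt are hypothetical names for illustration, not part of the SDK.

```python
# Hypothetical lookup table; the model IDs are the ones listed in this lesson.
MODELS = {
    "haiku": "claude-haiku-4-5",
    "sonnet": "claude-sonnet-5",
    "opus": "claude-opus-5",
    "fable": "claude-fable-5-1",
}


def build_request(tier: str, prompt: str, max_tokens: int = 300) -> dict:
    """Hypothetical helper: build keyword arguments for client.messages.create()."""
    return {
        "model": MODELS[tier],  # the only field that depends on the tier
        "max_tokens": max_tokens,
        "messages": [{"role": "user", "content": prompt}],
    }


request = build_request("sonnet", "Summarize this ticket.")
print(request["model"])  # claude-sonnet-5
```

You'd send it with client.messages.create(**request). Keeping the IDs in one table means a model upgrade is a one-line change.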

Start with a simple evaluation

Before you write production code, set up a simple evaluation: a set of example inputs that you run through each model and score against what good output means for your use case. You don't need anything fancy — 20 or 30 representative examples from your actual workload is enough to start.
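
A minimal sketch of such an eval, assuming a classification task where "good" means an exact label match. The examples, the score function, and fake_model are all hypothetical; fake_model stands in for a real API call so the sketch runs offline.

```python
from typing import Callable

# Hypothetical (input, expected label) pairs; use 20 or 30 from your real workload.
EXAMPLES = [
    ("Invoice #1042, due in 30 days", "invoice"),
    ("Request for proposal: office cleaning", "rfp"),
    ("Weekly status for the client", "update"),
]


def score(ask: Callable[[str], str], examples: list) -> float:
    """Hypothetical scorer: fraction of examples whose answer matches the label."""
    passed = sum(
        ask(text).strip().lower() == expected for text, expected in examples
    )
    return passed / len(examples)


def fake_model(text: str) -> str:
    """Hypothetical stand-in for an API call; it never answers 'rfp'."""
    return "invoice" if "invoice" in text.lower() else "update"


print(f"{score(fake_model, EXAMPLES):.0%}")  # 67%
```

Exact match suits labels and extracted fields. For open-ended writing, you'd swap in a rubric or a human rating instead.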

Then work your way up the tiers:

  1. Run your examples through Haiku first. If the quality holds, you're done, and you just saved a lot of money.
  2. If it doesn't, step up to Sonnet.
  3. Only reach for Opus when Sonnet falls short on your examples too.
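
Those three steps can be sketched as a loop that stops at the first model to clear your bar. The cheapest_passing helper, the 0.9 threshold, and the scores are assumptions made up for illustration, not measured results.

```python
from typing import Callable, Optional

# Ordered from cheapest to most expensive.
LADDER = ["claude-haiku-4-5", "claude-sonnet-5", "claude-opus-5"]


def cheapest_passing(
    evaluate: Callable[[str], float], threshold: float = 0.9  # assumed quality bar
) -> Optional[str]:
    """Hypothetical helper: first model whose eval score meets the threshold."""
    for model in LADDER:
        if evaluate(model) >= threshold:
            return model  # stop here; pricier models are never evaluated
    return None  # no model on the ladder was good enough


# Made-up scores standing in for real eval runs.
made_up_scores = {
    "claude-haiku-4-5": 0.80,
    "claude-sonnet-5": 0.93,
    "claude-opus-5": 0.97,
}
print(cheapest_passing(lambda model: made_up_scores[model]))  # claude-sonnet-5
```

Returning early also keeps the eval itself cheap: if Haiku passes, you never pay for the Sonnet and Opus runs.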

Comparing the tiers side by side

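Let's see the difference between the tiers instead of just talking about it. We'll send the same prompt through Haiku, Sonnet, and Opus and watch the latency and token counts. The prompt here is a placeholder asking for a two-sentence definition, so swap in your own:

python
import time

import anthropic

client = anthropic.Anthropic()  # reads ANTHROPIC_API_KEY from the environment
prompt = "Define latency in two sentences."  # placeholder prompt; use your own
models = ["claude-haiku-4-5", "claude-sonnet-5", "claude-opus-5"]

for model in models:
    start = time.perf_counter()
    response = client.messages.create(
        model=model,
        max_tokens=300,
        messages=[{"role": "user", "content": prompt}],
    )
    elapsed = time.perf_counter() - start  # wall-clock latency in seconds
    print(model, f"{elapsed:.2f}s", response.usage)
    print("".join(block.text for block in response.content if block.type == "text"))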

Two things are going on here:

  • The loop swaps the model field on each request. Same prompt, same max_tokens; only the model changes.
  • response.usage gives you the input and output token counts straight from the API, and those counts are what your bill is calculated on.
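
To turn those token counts into dollars, here's a rough sketch, assuming separate per-million-token prices for input and output and ignoring extras like prompt caching. The estimate_cost helper, the prices, and the token counts are placeholders, not real rates; check current pricing for each model.

```python
from types import SimpleNamespace


def estimate_cost(usage, input_per_mtok: float, output_per_mtok: float) -> float:
    """Hypothetical helper: dollar cost of one request, given per-million-token prices."""
    return (
        usage.input_tokens * input_per_mtok + usage.output_tokens * output_per_mtok
    ) / 1_000_000


# Stand-in for response.usage, with made-up token counts.
usage = SimpleNamespace(input_tokens=20, output_tokens=60)

# Placeholder prices: $2 per million input tokens, $10 per million output tokens.
cost = estimate_cost(usage, input_per_mtok=2.0, output_per_mtok=10.0)
print(f"${cost:.5f}")  # $0.00064
```

Multiply the per-request figure by your expected volume to see how much the gap between tiers really matters.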

Run it and you'll see three models and three sets of numbers. Ask for a two-sentence definition, and Opus takes the longest and reads the most polished, but on a task this small that polish is wasted. Sonnet tightens the writing up a little. And Haiku comes back, often in under a second, with a very competent two-sentence answer. It's a perfect fit for this kind of task.

And that's the whole point: the right model is the cheapest one whose output you'd actually ship. For a definition, Haiku is plenty. For drafting a regulatory response, you'd run the same comparison and probably end up on Opus. The eval is the same shape every single time.

Routing different work to different models

In a real app, you'd route different kinds of work to different models inside the same endpoint. Take an operations dashboard with a document processing route:

  • Every incoming file gets classified with Haiku.
  • Client updates get drafted with Sonnet.
  • Only RFP responses reach for Opus.

One queue, three models, picked per task.
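
A minimal sketch of that route, assuming Haiku's label decides which model (if any) drafts next. The labels, prompts, process function, and fake_call are hypothetical; in a real app, call would wrap client.messages.create and return the response text.

```python
from typing import Callable, Optional, Tuple

CLASSIFIER = "claude-haiku-4-5"  # sees every incoming file
DRAFTERS = {  # hypothetical labels mapped to drafting models
    "client_update": "claude-sonnet-5",
    "rfp": "claude-opus-5",
}


def process(text: str, call: Callable[[str, str], str]) -> Tuple[str, Optional[str]]:
    """Hypothetical handler: classify a file, then draft with the matching model."""
    prompt = f"Reply with one label (client_update, rfp, other):\n{text}"
    label = call(CLASSIFIER, prompt).strip().lower()
    model = DRAFTERS.get(label)
    if model is None:
        return label, None  # nothing to draft, so no second call
    return label, call(model, f"Write the {label} draft for this file:\n{text}")


used = []


def fake_call(model: str, prompt: str) -> str:
    """Hypothetical stand-in for the API; records which models were called."""
    used.append(model)
    if model == CLASSIFIER:
        return "rfp" if "RFP" in prompt else "other"
    return "draft text"


process("RFP: office cleaning", fake_call)
print(used)  # ['claude-haiku-4-5', 'claude-opus-5']
```

The cheap model runs on every file, while the expensive one runs only on the files that need it.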

Recap

  • Anthropic offers four model tiers: Fable for the highest available capability, Opus for hard problems, Sonnet for daily work, and Haiku for volume.
  • Set up a simple evaluation (20 or 30 representative examples from your real workload) before writing production code.
  • Run the eval from Haiku upward and stop at the cheapest model whose output you'd actually ship.
  • response.usage reports the input and output token counts your bill is based on.
  • In production, route different tasks to different models inside the same endpoint instead of picking one model for everything.