Claude Academy
Quiz 1 of 1 · Claude Platform 101
Claude Platform 101 quiz
Quiz · 3 min
What is the Claude Platform?
  What is the Claude Platform?
  Your first API call
  Choosing the right model

Teaching your agent
  The agent loop explained
  What is tool use?
  What is thinking?

Extending your agent
  Built-in tools
  Skills
  MCP
  Context management

Managed Agents
  What are managed agents?
  Building your first managed agent

Building with Claude Code
  Building with Claude Code

Quiz
  Claude Platform 101 quiz
Completion badge