Skills

Skills are folders of instructions, scripts, and resources that Claude loads dynamically to perform better on specialized tasks. At the core of every Skill is a SKILL.md file, which holds the instructions. You upload the folder once, then attach the Skill to any messages.create call. You're teaching Claude how you do something: your status report format, your review checklist, your release notes. Claude reads the Skill, follows the procedure, and produces output in your format.
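
To make that folder concrete, here's a minimal sketch that writes a small Skill to disk: one SKILL.md, one script, and one resource. SKILL.md opens with YAML frontmatter carrying the name and description. The release-notes Skill, the scripts/ and resources/ subfolders, the file contents, and the write_skill helper are all hypothetical.

```python
import tempfile
from pathlib import Path

# Hypothetical Skill contents, keyed by path relative to the Skill folder.
FILES = {
    # Instructions: YAML frontmatter first, then the procedure itself.
    "SKILL.md": (
        "---\n"
        "name: release-notes\n"
        "description: Writes release notes in our team's format.\n"
        "---\n\n"
        "Follow resources/template.md.\n"
        "Run scripts/count_changes.py to total the changes.\n"
    ),
    # Script: counts the non-empty lines it receives on stdin.
    "scripts/count_changes.py": (
        "import sys\n"
        "print(sum(1 for line in sys.stdin if line.strip()))\n"
    ),
    # Resource: a template the instructions point to.
    "resources/template.md": "Added\n\nChanged\n\nFixed\n",
}


def write_skill(folder: Path) -> list[str]:
    """Hypothetical helper: write FILES under folder and list what was written."""
    for relative_path, text in FILES.items():
        path = folder / relative_path
        path.parent.mkdir(parents=True, exist_ok=True)
        path.write_text(text, encoding="utf-8")
    return sorted(
        p.relative_to(folder).as_posix() for p in folder.rglob("*") if p.is_file()
    )


# A temporary directory keeps the demo from leaving files behind.
with tempfile.TemporaryDirectory() as tmp:
    layout = write_skill(Path(tmp) / "release-notes")

print(layout)  # ['SKILL.md', 'resources/template.md', 'scripts/count_changes.py']
```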

Skills vs. tools

It's worth being clear on the difference, because the two solve different problems:

  • Tools connect Claude to data and actions. For "look up this code section" or "send this email," Claude calls the tool, and code outside the model does the work.
  • Skills teach Claude a procedure. For "generate the daily status report following this template," the Skill is a playbook Claude reads and follows, which sometimes means running the bundled scripts itself.

A simple way to remember it: tools are about what Claude can do, while Skills are about how you want it done.

Side-by-side comparison of tools and Skills: tools connect to data, take actions, and run code — what Claude can do; Skills teach a procedure with just instructions, no code runs — how you want it done
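
The difference also shows up in what you write for each one. In this rough sketch, the tool is a schema plus a handler your application runs, while the Skill is text for Claude to read. The send_email tool, the OUTBOX list, the run_tool dispatcher, and the Skill wording are hypothetical.

```python
# A tool: a schema that tells Claude which arguments to supply.
# The send_email tool is hypothetical.
send_email_tool = {
    "name": "send_email",
    "description": "Send an email to one recipient.",
    "input_schema": {
        "type": "object",
        "properties": {"to": {"type": "string"}, "body": {"type": "string"}},
        "required": ["to", "body"],
    },
}

OUTBOX = []  # hypothetical stand-in for a real mail service


def run_tool(name: str, tool_input: dict) -> str:
    """Hypothetical dispatcher: your code performs the action Claude asked for."""
    if name != send_email_tool["name"]:
        raise ValueError(f"unknown tool: {name}")
    OUTBOX.append(tool_input)
    return f"sent to {tool_input['to']}"


# A Skill: a procedure for Claude to read and follow (hypothetical wording).
skill_md = (
    "---\n"
    "name: status-report\n"
    "description: Formats the daily status report.\n"
    "---\n\n"
    "List finished work first, then blockers, then a short summary.\n"
)

result = run_tool("send_email", {"to": "pm@example.com", "body": "Report is ready."})
print(result)  # sent to pm@example.com
```

The two can work together: a Skill can describe how the report should read, and a tool can deliver it.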

One more thing worth knowing: Skills don't load fully into context at startup. Only each Skill's name and description load at first. When Claude decides a Skill is relevant to the task, it loads the full Skill into context. That keeps your context lean even when many Skills are available.
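
Here's a toy model of that two-stage loading. It isn't how the platform implements it; it only shows what sits in context before and after a Skill is picked. Both Skills and both helper functions are hypothetical, and the choice of Skill is hard-coded where Claude would normally make it.

```python
# Hypothetical Skills: a short description plus the full instructions.
SKILLS = {
    "status-report": {
        "description": "Formats the daily status report.",
        "body": "List finished work, then blockers, then a short summary.",
    },
    "review-checklist": {
        "description": "Checks a change against our review rules.",
        "body": "Confirm that tests, docs, and a rollback plan are present.",
    },
}


def startup_context() -> list[str]:
    """Stage 1 (hypothetical helper): one name-and-description line per Skill."""
    return [f"{name}: {entry['description']}" for name, entry in SKILLS.items()]


def load_skill(context: list[str], name: str) -> list[str]:
    """Stage 2 (hypothetical helper): append the full body of one chosen Skill."""
    return context + [SKILLS[name]["body"]]


before = startup_context()
after = load_skill(before, "status-report")  # hard-coded stand-in for Claude's choice

print(len(before), len(after))  # 2 3
```

Because the name and description are all Claude sees at first, they're what it has to go on when deciding whether to load the rest.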

Uploading a Skill

Skills are uploaded once to your workspace, then referenced by ID. You can upload directly on the Claude Platform, or do it programmatically:

python
import anthropic
from anthropic.lib import files_from_dir

client = anthropic.Anthropic()  # reads ANTHROPIC_API_KEY from the environment

skill = client.skills.create(
    display_name="Status Report Generator",
    files=files_from_dir("status-report-skill"),  # folder containing SKILL.md
)

print(skill.id)  # reference this ID in future requests

For this example, I want a status report generator. All the rules for what makes a good status report (sections, tone, how to summarize, how to handle blockers) live in a Skill packaged ahead of time. The activity log itself is just a string passed in at request time.
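
As a sketch of what those rules could look like, this script writes a SKILL.md into a status-report-skill folder, the same name the upload call uses. The wording of every rule, the section order, and the create_skill_folder helper are assumptions for illustration, not the exact Skill behind this example.

```python
import tempfile
from pathlib import Path

# Assumed rules: replace the wording and section order with your team's own.
SKILL_MD = """\
---
name: status-report-skill
description: Turns a raw activity log into the team's daily status report.
---

Sections, in this order: Done, Blockers, Summary.
Tone: plain and factual, one line per item.
Summarizing: merge related log entries into a single item.
Blockers: say what is blocked and on whom; write "None" if there are none.
"""


def create_skill_folder(parent: Path) -> Path:
    """Hypothetical helper: create parent/status-report-skill/SKILL.md."""
    folder = parent / "status-report-skill"
    folder.mkdir(parents=True, exist_ok=True)
    skill_file = folder / "SKILL.md"
    skill_file.write_text(SKILL_MD, encoding="utf-8")
    return skill_file


# Write into a temporary directory, then read the file back.
with tempfile.TemporaryDirectory() as tmp:
    skill_file = create_skill_folder(Path(tmp))
    written = skill_file.read_text(encoding="utf-8")

print(written.splitlines()[1])  # name: status-report-skill
```

Calling create_skill_folder(Path(".")) instead would leave the folder in your working directory, ready for files_from_dir("status-report-skill").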

Attaching a Skill to a request

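Skills attach to a request through the container parameter: a skills array inside container, where each entry gives a type, a skill_id, and a version. Here's the full call for the status report generator. It reuses client and skill from the upload step, and it assumes the log is stored in a hypothetical file named activity_log.txt:

python
from pathlib import Path

# Assumption: activity_log.txt is a hypothetical file; any string works here.
activity_log = Path("activity_log.txt").read_text(encoding="utf-8")

response = client.messages.create(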
    model="claude-opus-5",
    max_tokens=4096,
    container={
        "skills": [
            {
                "type": "custom",
                "skill_id": skill.id,
                "version": "latest",
            }
        ]
    },
    tools=[
        {
            "type": "code_execution_20250825",
            "name": "code_execution",
        }
    ],
    messages=[
        {
            "role": "user",
            "content": f"Generate the daily status report from this activity log:\n\n{activity_log}",
        }
    ],
)

A few things worth pointing out:

  • We're calling the standard client.messages.create, with no beta header. Skills are generally available on the Claude API, so the skills-2025-10-02 beta header is no longer required; requests that still send it continue to work unchanged.
  • container.skills is where the Skill attaches. It's a list, so you can layer multiple Skills onto one call.
  • The code execution tool is turned on, and it's required: on the API, Skills run inside that tool's container, which is what lets a Skill's procedure do real work, like running scripts in a terminal.
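
Since container.skills is a list and code execution always has to come with it, one option is to build both arguments in a single place. This is a minimal sketch: the skill_options helper and the two Skill IDs are hypothetical, while the dictionary shapes are copied from the call above.

```python
def skill_options(*skill_ids: str, version: str = "latest") -> dict:
    """Hypothetical helper: build the container and tools arguments together."""
    return {
        "container": {
            # One entry per Skill; several entries layer Skills onto one call.
            "skills": [
                {"type": "custom", "skill_id": skill_id, "version": version}
                for skill_id in skill_ids
            ]
        },
        # Always included, because Skills run in this tool's container.
        "tools": [
            {"type": "code_execution_20250825", "name": "code_execution"}
        ],
    }


# Placeholder IDs: real ones come from skill.id after an upload.
options = skill_options("STATUS_REPORT_ID", "REVIEW_CHECKLIST_ID")
print(len(options["container"]["skills"]))  # 2
```

Passing **options to client.messages.create, alongside model, max_tokens, and messages, attaches both Skills without the risk of forgetting the tool.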

Running it

The output is a status report formatted the way the Skill specifies. The sections, the tone, and the blocker handling all come from the SKILL.md file you uploaded. The user prompt is one line plus the log; the procedure lives in the Skill.
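
To print the report, you need to pull it out of response.content, which is a list of blocks and can include code execution activity alongside text. Here's a minimal sketch, assuming the Skill returns the report as text rather than as a file. The report_text helper and the hand-built fake_response are hypothetical, so the snippet runs without an API call.

```python
from types import SimpleNamespace


def report_text(response) -> str:
    """Hypothetical helper: join the text blocks and skip every other block type."""
    return "\n".join(block.text for block in response.content if block.type == "text")


# Hand-built stand-in for a real response (placeholder content).
fake_response = SimpleNamespace(
    content=[
        SimpleNamespace(type="server_tool_use"),  # tool activity, has no .text
        SimpleNamespace(type="text", text="Done\n- placeholder item"),
        SimpleNamespace(type="text", text="Blockers\n- None"),
    ]
)

report = report_text(fake_response)
print(report)
```

With a real call, print(report_text(response)) works the same way. Text blocks can also hold Claude's remarks between tool calls, so check what comes back before showing it to users.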

[Figure: Terminal output of the generated daily status report, with Done and Blockers sections and a summary formatted by the Skill]

In a production app, this is how a team standardizes output across an entire feature. With a daily status report endpoint built on this call, every PM gets the same structure, the same tone, and the same sections in the same order, without anyone copy-pasting a template into a prompt.

[Figure: A project management app with a Daily reports page, where each project's activity log has a one-click Generate report button backed by the Skill]
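
The function behind a button like that could look something like this sketch: the Skill is fixed, and only the activity log changes per request. The generate_report function, the placeholder Skill ID, and the stub client are hypothetical; the stub records calls instead of contacting the API.

```python
from types import SimpleNamespace

STATUS_SKILL_ID = "PLACEHOLDER_SKILL_ID"  # hypothetical; use skill.id from the upload


def generate_report(client, activity_log: str) -> str:
    """Hypothetical endpoint logic: same Skill every time, different log."""
    response = client.messages.create(
        model="claude-opus-5",
        max_tokens=4096,
        container={
            "skills": [
                {"type": "custom", "skill_id": STATUS_SKILL_ID, "version": "latest"}
            ]
        },
        tools=[{"type": "code_execution_20250825", "name": "code_execution"}],
        messages=[
            {
                "role": "user",
                "content": f"Generate the daily status report from this activity log:\n\n{activity_log}",
            }
        ],
    )
    return "\n".join(b.text for b in response.content if b.type == "text")


calls = []


def fake_create(**kwargs):
    """Stub for messages.create: record the arguments, return canned text."""
    calls.append(kwargs)
    return SimpleNamespace(content=[SimpleNamespace(type="text", text="stub report")])


stub_client = SimpleNamespace(messages=SimpleNamespace(create=fake_create))
reports = [generate_report(stub_client, log) for log in ("log A", "log B")]

# Both requests carry the same Skill; only the message differs.
print(calls[0]["container"] == calls[1]["container"])  # True
```

Swap stub_client for anthropic.Anthropic() to make real calls. Taking the client as an argument keeps the function easy to test.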

Recap

  • Skills package your procedures. A SKILL.md file (plus any scripts and resources) teaches Claude how you want something done.
  • Tools vs. Skills: tools are about what Claude can do; Skills are about how you want it done.
  • Skills load progressively. Only the name and description load at startup; the full Skill loads into context when Claude decides to use it.
  • Upload once with client.skills.create, then attach with container.skills on any messages.create call. It's a list, so you can layer multiple Skills.
  • Always turn on code execution. On the API it's required, because Skills run inside the code execution tool's container.
  • Reach for a Skill when the how matters as much as the what.