The agent loop explained

Lesson 4 · 7 min

You've made API calls, but a single call only returns one response. If you want to automate a workflow, Claude needs to act, look at the result, decide what's next, and keep going. That pattern is what people mean when they talk about agentic workflows.

What an agent actually is

An agent is Claude working autonomously: your code handles the other side of the messaging loop, so no human has to reply between turns. The agent receives a task, Claude picks a tool, your code runs it, and the cycle repeats until Claude decides the task is done.

The simplest agent loop looks like this:

  1. Send a message to Claude with tools available.
  2. Claude responds with either a final answer or a request to use a tool you defined.
  3. Your code executes that tool.
  4. You send the result back to Claude.
  5. Repeat as long as the stop reason is tool_use. end_turn means Claude is done, and any other stop reason also ends the loop.

Think of it as a conversation where the turns alternate: the user kicks things off, the agent calls a tool, the tool returns a result, and the agent keeps going until it has an answer.
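
To make the alternation concrete, here is a sketch of what the message history might hold after one tool round trip. The id (toolu_example) and the text values are made up for illustration.

```python
# Hypothetical history after one tool call; the id and text are invented.
messages = [
    # The user kicks things off.
    {"role": "user", "content": "What should I wear in Austin today?"},
    # Claude asks for a tool instead of answering.
    {"role": "assistant", "content": [
        {"type": "tool_use", "id": "toolu_example",
         "name": "get_weather", "input": {"city": "Austin"}},
    ]},
    # Your code replies with the result, quoting the id of the request.
    {"role": "user", "content": [
        {"type": "tool_result", "tool_use_id": "toolu_example",
         "content": "95F, sunny"},
    ]},
    # Claude now has what it needs to answer.
    {"role": "assistant", "content": [
        {"type": "text", "text": "Wear something light."},
    ]},
]

roles = [message["role"] for message in messages]
print(roles)  # ['user', 'assistant', 'user', 'assistant']
```

There is no separate tool role here: the tool's result travels in a user message, and tool_use_id is what ties it to the request it answers.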

A minimal working example

To see this loop run end to end without dragging in a database or a UI, we'll wire up a fake tool called get_weather and ask Claude what to wear in Austin today. Claude has no way to know the weather on its own, so it has to call the tool, read the result, and then give you an answer.

Here's the whole script:

python
import anthropic

client = anthropic.Anthropic()

# The tools array tells Claude what's available:
# a name, a description, and a JSON schema for the inputs.
tools = [
    {
        "name": "get_weather",
        "description": "Get the current weather for a city.",
        "input_schema": {
            "type": "object",
            "properties": {
                "city": {
                    "type": "string",
                    "description": "The city to get weather for",
                }
            },
            "required": ["city"],
        },
    }
]

# run_tool is just a hardcoded lookup.
# In a real app, this would hit your database, an API, whatever.
def run_tool(name, tool_input):
    if name == "get_weather":
        return f"Weather in {tool_input['city']}: 95F, sunny"
    raise ValueError(f"Unknown tool: {name}")

messages = [
    {"role": "user", "content": "What should I wear in Austin today?"}
]

# The agent loop. Each iteration sends messages to Claude
# and switches on the response's stop reason.
while True:
    response = client.messages.create(
        model="claude-sonnet-5",
        max_tokens=1024,
        tools=tools,
        messages=messages,
    )

    if response.stop_reason == "end_turn":
        # Claude is done. Print the final text and break.
        for block in response.content:
            if block.type == "text":
                print(block.text)
        break

    elif response.stop_reason == "tool_use":
        # Find the tool use blocks in the response and run each one.
        tool_results = []
        for block in response.content:
            if block.type == "tool_use":
                result = run_tool(block.name, block.input)
                tool_results.append(
                    {
                        "type": "tool_result",
                        "tool_use_id": block.id,
                        "content": result,
                    }
                )

        # Push the assistant's response and our tool results
        # back into messages, then loop again so Claude can answer.
        messages.append({"role": "assistant", "content": response.content})
        messages.append({"role": "user", "content": tool_results})

    else:
        # Any other stop reason, such as max_tokens or refusal.
        # Nothing in messages has changed, so stop here. Looping
        # again would pay for the same request over and over.
        print(f"Stopped early: {response.stop_reason}")
        break

Three pieces to notice:

  • The tools array tells Claude what's available: a name, a description, and a JSON schema for the inputs.
  • run_tool is just a hardcoded lookup. In a real app, this would hit your database, an API, whatever.
  • The while loop is the agent loop. Each iteration sends the messages to Claude and switches on the response's stop reason. On end_turn, Claude is done, so print the final text and break. On tool_use, find the tool use blocks, run each one, push the assistant's response and your tool results back into messages, and loop again so Claude can answer. On anything else, print the stop reason and break.

Don't leave out that last branch. Without it, a reply that's cut off at max_tokens adds nothing to messages, so the loop sends the same request again and you pay for it every time. The docs list every stop reason and what to do about it.
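
You can see the failure without spending anything. This is a minimal sketch, assuming a hypothetical fake_create that always reports max_tokens; the max_turns cap is also an addition, there so the broken version terminates.

```python
def fake_create(messages):
    """Hypothetical stand-in for the API: every reply is cut off."""
    return "max_tokens"


def requests_sent(has_last_branch, max_turns=5):
    """Return a copy of every request the loop would send."""
    messages = [{"role": "user", "content": "Write a long report."}]
    sent = []
    for _ in range(max_turns):  # assumed safety cap, not in the script above
        sent.append(list(messages))
        stop_reason = fake_create(messages)
        if stop_reason == "end_turn":
            break
        elif stop_reason == "tool_use":
            messages.append({"role": "user", "content": "tool results"})
        elif has_last_branch:
            break  # any other stop reason ends the loop
    return sent


print(len(requests_sent(has_last_branch=False)))  # 5
print(len(requests_sent(has_last_branch=True)))   # 1
```

Without the branch, all five requests are identical and only the cap stops them. A cap like this can be worth keeping in real code too, since it bounds the cost if Claude keeps requesting tools.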

Running it

When you run the script, the loop typically takes two turns:

  1. Turn one: the stop reason is tool_use. Claude requests get_weather for Austin, and your code returns the temperature and conditions.
  2. Turn two: the stop reason is end_turn, and Claude tells you to wear something light and breathable.

[Figure: terminal output of the agent loop. Turn 1 stops with tool_use and calls get_weather for Austin; turn 2 stops with end_turn and Claude prints its final clothing recommendations.]

Two API calls, one tool execution, one final answer. That's the entire loop. Every agent you build on the Claude API follows this same pattern.
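
The script only prints the final text, so the turns themselves stay hidden. One way to watch them, with no API key, is to log each stop reason and replay canned replies. In this sketch, ScriptedClient, run_agent, the id, and the reply text are all hypothetical and not part of the anthropic SDK.

```python
from types import SimpleNamespace as NS


class ScriptedClient:
    """Hypothetical test double that returns canned replies in order."""

    def __init__(self, replies):
        self._replies = iter(replies)
        self.messages = self  # lets client.messages.create(...) resolve here

    def create(self, **kwargs):
        return next(self._replies)


def run_agent(client, messages, run_tool):
    """Run the loop; return the stop reasons seen and the last reply's text."""
    trace = []
    while True:
        # A real call also needs model, max_tokens, and tools.
        response = client.messages.create(messages=messages)
        trace.append(response.stop_reason)
        print(f"turn {len(trace)}: {response.stop_reason}")
        if response.stop_reason != "tool_use":
            text = "".join(b.text for b in response.content if b.type == "text")
            return trace, text
        results = [
            {"type": "tool_result", "tool_use_id": b.id,
             "content": run_tool(b.name, b.input)}
            for b in response.content if b.type == "tool_use"
        ]
        messages.append({"role": "assistant", "content": response.content})
        messages.append({"role": "user", "content": results})


client = ScriptedClient([
    NS(stop_reason="tool_use", content=[
        NS(type="tool_use", id="toolu_example",
           name="get_weather", input={"city": "Austin"})]),
    NS(stop_reason="end_turn", content=[
        NS(type="text", text="Wear something light and breathable.")]),
])
history = [{"role": "user", "content": "What should I wear in Austin today?"}]
trace, answer = run_agent(client, history, lambda name, args: "95F, sunny")
# turn 1: tool_use
# turn 2: end_turn
```

Passing the client in as an argument is what makes this swap possible, and the same trick lets you unit test the loop.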

The same loop in production

In a real environment, this same loop powers something like an auto-review endpoint: a compliance agent that reads a structural report, looks up the relevant building codes via a tool, and writes risk findings back to the database one by one as it works.

[Figure: a compliance review dashboard listing uploaded structural reports, each with a Run auto-review button that kicks off the agent.]
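
The tool side of an agent like that might look roughly like this. It's a sketch under assumptions: the tool names (lookup_code, record_finding), the table columns, the section id, and the in-memory SQLite database are all hypothetical.

```python
import sqlite3

# Assumed schema and placeholder data, for illustration only.
db = sqlite3.connect(":memory:")
db.execute("CREATE TABLE risk_finding (report_id INTEGER, section TEXT, note TEXT)")
CODES = {"SEC-1": "Placeholder text for a building code section."}


def lookup_code(args):
    return CODES[args["section"]]


def record_finding(args):
    with db:  # commits this one finding as soon as the insert succeeds
        db.execute(
            "INSERT INTO risk_finding VALUES (?, ?, ?)",
            (args["report_id"], args["section"], args["note"]),
        )
    return "Finding saved."


HANDLERS = {"lookup_code": lookup_code, "record_finding": record_finding}


def tool_result(tool_use_id, name, args):
    """Run one tool and wrap the outcome as a tool_result block."""
    block = {"type": "tool_result", "tool_use_id": tool_use_id}
    try:
        block["content"] = HANDLERS[name](args)
    except Exception as exc:
        # Report the failure to Claude instead of crashing the loop.
        block["content"] = f"{type(exc).__name__}: {exc}"
        block["is_error"] = True
    return block


saved = tool_result("toolu_1", "record_finding",
                    {"report_id": 7, "section": "SEC-1", "note": "Needs review."})
missing = tool_result("toolu_2", "lookup_code", {"section": "SEC-9"})
print(saved["content"])    # Finding saved.
print(missing["content"])  # KeyError: 'SEC-9'
```

Real tools can fail, so this version returns the error with is_error set, which gives Claude a chance to try a different section instead of ending the review.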

The shape of the loop is identical to what you just ran. The differences are:

  • Real tools replace the mock weather lookup.
  • Results stream back to the UI as server-sent events.
  • Findings are persisted to a risk-finding table.
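
The streaming piece can be sketched as a generator that emits one server-sent event per step. The event names (tool_call, done), the tool name, and the canned responses are assumptions; in a real endpoint the responses would come from the loop itself.

```python
import json


def sse(event, data):
    """Format one server-sent event; a blank line terminates it."""
    return f"event: {event}\ndata: {json.dumps(data)}\n\n"


def stream_review(responses):
    """Yield an event per tool call, then a final event when the loop ends."""
    for response in responses:
        for block in response["content"]:
            if block["type"] == "tool_use":
                yield sse("tool_call", {"name": block["name"]})
        if response["stop_reason"] != "tool_use":
            yield sse("done", {"stop_reason": response["stop_reason"]})
            return


# Hypothetical responses standing in for two iterations of the loop.
canned = [
    {"stop_reason": "tool_use",
     "content": [{"type": "tool_use", "name": "search_codes"}]},
    {"stop_reason": "end_turn",
     "content": [{"type": "text", "text": "Review complete."}]},
]
events = list(stream_review(canned))
print("".join(events), end="")
```

Served with the text/event-stream content type, these events let the UI show progress while the agent is still working, rather than waiting for the whole review to finish.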

[Figure: the review trace of a running compliance agent, showing dozens of tool calls searching the building-code library and looking up specific code sections as the loop iterates.]

Recap

  • An agent is Claude in a loop: observe, decide, act, repeat.
  • The loop is simple: send messages with tools, run any tool Claude requests, feed the result back, and stop when the stop reason is anything but tool_use.
  • You own the loop and the tools. Claude owns the reasoning.
  • The same loop shape scales from a mock weather demo to a production compliance agent; only the tools and plumbing change.
  • When you don't want to own the loop, managed agents run this exact loop for you on Anthropic's infrastructure.