What are managed agents?

Lesson 117 min

Claude Managed Agents is a suite of APIs for building and deploying agents at scale. You define agents with specific tools, personas, and capabilities. You configure sandbox environments with the right packages and network controls. Then you fire off sessions from your own application, and Claude does the work inside an isolated container with full file system access, bash execution, and web search.

The agent loop, hosted for you

Under the hood, this is an agent loop: Claude reasons, calls a tool, reads the result, and repeats until the job is done. If you've built agents before, you've probably written this kind of loop yourself. Managed Agents hosts that same loop on Anthropic's infrastructure, so you don't have to run it.
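
To see what you're handing off, here's a minimal sketch of the do-it-yourself version of that loop. The message format, `run_agent`, `stub_model`, and the `word_count` tool are all hypothetical stand-ins, not the Claude API, and the stub replaces a real model call so the example runs on its own.

```python
from collections.abc import Callable

# Assumption: messages are plain dicts. This is not the Claude API format.
Message = dict[str, str]


def run_agent(
    model: Callable[[list[Message]], Message],
    tools: dict[str, Callable[[str], str]],
    task: str,
    max_steps: int = 10,
) -> str:
    """Hypothetical loop: reason, call a tool, read the result, repeat."""
    history: list[Message] = [{"role": "user", "content": task}]
    for _ in range(max_steps):
        step = model(history)  # The model decides what to do next.
        history.append(step)
        if "tool" not in step:  # No tool request means the job is done.
            return step["content"]
        result = tools[step["tool"]](step["input"])  # Run the requested tool.
        history.append({"role": "tool", "content": result})  # Feed it back.
    raise RuntimeError("step limit reached before the job was done")


def stub_model(history: list[Message]) -> Message:
    """Hypothetical stand-in for Claude: call one tool, then answer."""
    last = history[-1]
    if last["role"] == "user":
        return {"role": "assistant", "tool": "word_count", "input": last["content"]}
    return {"role": "assistant", "content": f"The task has {last['content']} words."}


tools = {"word_count": lambda text: str(len(text.split()))}  # Hypothetical tool.
answer = run_agent(stub_model, tools, "optimize website performance")
print(answer)  # The task has 3 words.
```

The `max_steps` cap is a common safeguard in hand-written loops: it stops a model that keeps requesting tools from running forever.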

You'll find Managed Agents in its own section of the Claude Console.

The best way to understand what this unlocks is to walk through a few examples.

Example 1: A Kanban board that does the work

Picture a Kanban board built on top of Managed Agents. Dragging a ticket into the "in progress" column automatically fires off a session. Say the ticket reads "optimize website performance." Here's what happens:

  1. Your back end creates a session.
  2. The session points to an environment you configured with Lighthouse and Puppeteer pre-installed.
  3. Your GitHub repo gets mounted into the container.
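
The steps above can be sketched as a small back-end handler that gathers the pieces a session needs. `Environment`, `SessionRequest`, `on_ticket_moved`, and the environment and repo names are hypothetical; they show the shape of the data, not the actual Managed Agents request format.

```python
from dataclasses import dataclass
from typing import Optional


@dataclass(frozen=True)
class Environment:
    """Hypothetical model of a sandbox configured ahead of time."""
    name: str
    packages: tuple[str, ...]


@dataclass(frozen=True)
class SessionRequest:
    """Hypothetical model of what the back end supplies for one session."""
    task: str
    environment: Environment
    repo: str  # GitHub repo to mount into the container.


# Configured once and reused by every ticket (the name is an assumption).
WEB_PERF_ENV = Environment("web-perf", ("lighthouse", "puppeteer"))


def on_ticket_moved(title: str, column: str, repo: str) -> Optional[SessionRequest]:
    """Build a session request only when a ticket enters "in progress"."""
    if column != "in progress":
        return None
    return SessionRequest(task=title, environment=WEB_PERF_ENV, repo=repo)


request = on_ticket_moved(
    "optimize website performance",
    "in progress",
    "example-org/example-site",  # Hypothetical repo.
)
print(request)
```

The environment is defined once, while the task and repo change per ticket, so each new session only has to point at it.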

Now Claude has the codebase, the tools, and a rubric that defines what done looks like:

  • Lighthouse score above 90
  • No render-blocking resources
  • All images lazy loaded

Claude runs the audit, then starts compressing images, inlining CSS, and deferring scripts. Every tool call streams back to the board in real time through the event stream, so you can watch the work as it happens.

Then the rubric kicks in. A separate grader, running in its own context window, evaluates the output against your criteria. Claude reads that feedback, goes back in, fixes what it missed, and resubmits. In the demo, that loop takes the Lighthouse score up to 96.
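
Here's a minimal sketch of that grade-and-revise cycle using the three rubric criteria. It swaps the separate grader for plain rule checks and swaps Claude for a stub, so `Audit`, `grade`, `revise`, `work_until_done`, and every starting number and score bump are hypothetical.

```python
from dataclasses import dataclass, replace


@dataclass(frozen=True)
class Audit:
    """Hypothetical summary of the submitted work."""
    score: int
    blocking_resources: int
    eager_images: int


def grade(audit: Audit) -> list[str]:
    """Rule-based stand-in for the grader: return the unmet criteria."""
    feedback = []
    if audit.score <= 90:
        feedback.append("score not above 90")
    if audit.blocking_resources > 0:
        feedback.append("render-blocking resources remain")
    if audit.eager_images > 0:
        feedback.append("some images are not lazy loaded")
    return feedback


def revise(audit: Audit, feedback: list[str]) -> Audit:
    """Stub for Claude: fix one issue per round (the +10 is made up)."""
    if "render-blocking resources remain" in feedback:
        return replace(audit, blocking_resources=0, score=audit.score + 10)
    if "some images are not lazy loaded" in feedback:
        return replace(audit, eager_images=0, score=audit.score + 10)
    return audit


def work_until_done(audit: Audit, max_rounds: int = 5) -> Audit:
    """Grade up to max_rounds times, revising after each failed grade."""
    for _ in range(max_rounds):
        feedback = grade(audit)
        if not feedback:
            return audit
        audit = revise(audit, feedback)
    raise RuntimeError("rubric not met within the round limit")


final = work_until_done(Audit(score=75, blocking_resources=3, eager_images=12))
print(final.score)  # 95
```

Notice that `grade` only sees the submitted result, never the reasoning that produced it.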

One more thing: you can drag a second ticket over while the first is still running. Two sessions, two containers, two separate tasks running in parallel.
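
From your back end's point of view, that overlap might look like the sketch below. `run_session`, the ticket names, and the timings are hypothetical, with `asyncio.sleep` standing in for waiting on work that happens in a remote container.

```python
import asyncio


async def run_session(ticket: str, seconds: float, log: list[str]) -> None:
    """Hypothetical stand-in for starting a session and awaiting its result."""
    log.append(f"start {ticket}")
    await asyncio.sleep(seconds)  # Simulates the remote work.
    log.append(f"end {ticket}")


async def main() -> list[str]:
    log: list[str] = []
    first = asyncio.create_task(run_session("ticket-1", 0.3, log))
    await asyncio.sleep(0.05)  # The second ticket is dragged over a bit later.
    second = asyncio.create_task(run_session("ticket-2", 0.05, log))
    await asyncio.gather(first, second)  # Wait for both to finish.
    return log


log = asyncio.run(main())
print(log)
```

The shorter second ticket starts and finishes while the first is still in flight, because neither session waits on the other.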

Example 2: A recurring research agent with memory

Here's a different shape of agent: one whose job is to track prices and plan changes across every SaaS tool your company pays for, with a report ready before stand-up.

On each run, the agent:

  • Searches the web for current pricing pages, checks for plan tier changes, and flags new features that might affect your contracts
  • Runs a cost analysis in Python inside the sandbox
  • Uses an Excel spreadsheet skill and writes an executive summary
  • Posts a link to Slack and creates a review task in Asana, both through MCP servers
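
The cost analysis step could be as simple as comparing what you pay now with the price the agent found on the web. This is one possible sketch, assuming per-seat monthly pricing; the tool names, seat counts, prices, and `annual_impact` are all hypothetical.

```python
from decimal import Decimal

# Hypothetical data: (tool, seats, contract price, current list price).
# Prices are assumed to be per seat, per month.
contracts = [
    ("tool-a", 40, Decimal("12.00"), Decimal("15.00")),
    ("tool-b", 10, Decimal("30.00"), Decimal("27.00")),
]


def annual_impact(seats: int, contract: Decimal, listed: Decimal) -> Decimal:
    """Yearly cost change if you renewed at the current list price."""
    return (listed - contract) * seats * 12


impact = {tool: annual_impact(seats, old, new) for tool, seats, old, new in contracts}
total = sum(impact.values())
print(total)  # 1080.00
```

`Decimal` keeps the currency arithmetic exact, which matters once these numbers land in a spreadsheet and an executive summary.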

The agent also reads from and writes to a memory store. Before it starts, it checks what it found last week. After it finishes, it stores what changed. So next Monday's report can say "compute costs are 15% lower since last week" instead of listing the same static pricing data every time.
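
Here's a minimal sketch of that read-compare-write pattern. It assumes a local JSON file in place of the real memory store and saves the latest snapshot so the next run has something to compare against; `weekly_report`, the file name, and the cost figures are hypothetical.

```python
import json
import tempfile
from pathlib import Path


def weekly_report(store: Path, current: dict[str, float]) -> list[str]:
    """Hypothetical run: read memory, report changes, then update memory."""
    # Assumption: a JSON file stands in for the memory store.
    previous = json.loads(store.read_text()) if store.exists() else {}
    lines = []
    for item, cost in current.items():
        old = previous.get(item)
        if old is None:
            lines.append(f"{item} costs recorded for the first time")
        elif cost != old:  # Assumes stored costs are positive.
            change = (cost - old) / old * 100
            direction = "lower" if change < 0 else "higher"
            lines.append(f"{item} costs are {abs(change):.0f}% {direction} than last week")
    store.write_text(json.dumps(current))  # Becomes next week's baseline.
    return lines


with tempfile.TemporaryDirectory() as tmp:
    memory = Path(tmp) / "memory.json"
    week_1 = weekly_report(memory, {"compute": 1000.0, "storage": 200.0})
    week_2 = weekly_report(memory, {"compute": 850.0, "storage": 200.0})

print(week_2)  # ['compute costs are 15% lower than last week']
```

Storage didn't move between runs, so the second report leaves it out.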

Example 3: Incident response with multiple agents

Now imagine an alert fires from your monitoring stack. A custom tool on your back end receives the alert payload and sends it into a new session as a tool result. This session uses multi-agent coordination:

  • A coordinator agent receives the alert and delegates to three specialists.
  • Each specialist runs in its own context window on the same shared file system.
  • The specialists report back, and the coordinator synthesizes their findings into a single incident summary.
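
The delegation above follows a fan-out, fan-in pattern, sketched here with threads standing in for agents and a temporary directory standing in for the shared file system. The three specialist roles, `specialist`, `coordinate`, and the alert text are assumptions, and joining strings replaces the synthesis a real coordinator would do.

```python
import tempfile
from concurrent.futures import ThreadPoolExecutor
from pathlib import Path

SPECIALISTS = ("logs", "metrics", "deploys")  # Hypothetical roles.


def specialist(name: str, alert: str, shared: Path) -> str:
    """Hypothetical specialist: private working state, shared files."""
    finding = f"{name}: reviewed '{alert}'"  # Stand-in for real investigation.
    (shared / f"{name}.txt").write_text(finding)  # Visible to the other agents.
    return finding  # Reported back to the coordinator.


def coordinate(alert: str, shared: Path) -> str:
    """Fan the alert out to every specialist, then merge their findings."""
    with ThreadPoolExecutor(max_workers=len(SPECIALISTS)) as pool:
        findings = list(pool.map(lambda n: specialist(n, alert, shared), SPECIALISTS))
    return "\n".join([f"Incident: {alert}", *findings])


with tempfile.TemporaryDirectory() as tmp:
    summary = coordinate("error rate spike", Path(tmp))
    shared_files = sorted(p.name for p in Path(tmp).iterdir())

print(summary)
```

The coordinator only handles each specialist's short finding, so the detail of each investigation stays out of its context.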

Before the summary goes to Slack, the permissions policy fires. You see the draft on screen, approve it, and the message goes out. Sensitive actions wait for a human.
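
Conceptually, that policy is a gate in front of certain tools. A minimal sketch, assuming a simple set of tool names that need approval: `NEEDS_APPROVAL`, `execute`, and the tool names are hypothetical and don't reflect how policies are actually configured.

```python
from collections.abc import Callable

NEEDS_APPROVAL = {"post_to_slack"}  # Hypothetical policy.


def execute(
    tool: str,
    payload: str,
    run: Callable[[str], None],
    ask_human: Callable[[str], bool],
) -> bool:
    """Run the tool unless it is gated and the human rejects the draft."""
    if tool in NEEDS_APPROVAL and not ask_human(payload):
        return False  # Rejected: nothing is sent.
    run(payload)
    return True


sent: list[str] = []  # Stand-in for the Slack channel.
approved = execute("post_to_slack", "Incident summary", sent.append, lambda draft: True)
rejected = execute("post_to_slack", "Rough draft", sent.append, lambda draft: False)
print(sent)  # ['Incident summary']
```

Tools outside the set skip `ask_human` entirely, so only the sensitive actions pause for review.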

Memory ties all of this together. The coordinator checks past incidents in the memory store and flags a pattern: "this looks like the DNS resolution issue from two weeks ago that was caused by a misconfigured TTL." The next time a similar alert fires, the agent starts with that context instead of diagnosing from scratch.
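
To make that lookup concrete, here's a toy version that scores past incidents by word overlap (Jaccard similarity). That technique is a swap-in for illustration, not how the coordinator actually spots a pattern; the incident records, the 0.5 threshold, and both functions are hypothetical.

```python
from typing import Optional

# Hypothetical contents of the memory store.
past_incidents = [
    {"summary": "DNS resolution failures on checkout", "cause": "misconfigured TTL"},
    {"summary": "disk full on build host", "cause": "log rotation disabled"},
]


def jaccard(a: str, b: str) -> float:
    """Shared words divided by total distinct words (inputs assumed non-empty)."""
    words_a, words_b = set(a.lower().split()), set(b.lower().split())
    return len(words_a & words_b) / len(words_a | words_b)


def find_similar(alert: str, threshold: float = 0.5) -> Optional[dict[str, str]]:
    """Return the closest past incident, or None if nothing is close enough."""
    best = max(past_incidents, key=lambda item: jaccard(alert, item["summary"]))
    return best if jaccard(alert, best["summary"]) >= threshold else None


match = find_similar("DNS resolution failures on search")
if match:
    print(f"Possible repeat, earlier cause: {match['cause']}")
```

A match is a lead to check first, not a diagnosis; when nothing clears the threshold, the investigation starts fresh.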

The building blocks

Across these examples, Managed Agents lets developers deliver a fully managed, stateful agent experience from these building blocks:

  • Agents: definitions with specific tools, personas, and capabilities
  • Sessions: individual runs you fire off from your own application
  • Environments: sandboxes with the right packages and network controls
  • Tools: including custom tools on your back end
  • MCP: connections to services like Slack and Asana
  • Memory: a store the agent reads before starting and writes to when done
  • Outcomes: rubrics and graders that define and check what done looks like
  • Multi-agent coordination: coordinators delegating to specialists

Recap

  • Claude Managed Agents is a suite of APIs for building and deploying agents at scale, hosted on Anthropic's infrastructure.
  • It runs the familiar agent loop (reason, call a tool, read the result, repeat) inside an isolated container with file system access, bash execution, and web search.
  • Sessions run in environments you configure, work in parallel, and stream tool calls back to your app in real time.
  • Rubrics and separate graders let you define success criteria; Claude iterates until it meets them.
  • Memory, MCP servers, custom tools, permissions policies, and multi-agent coordination round out the stateful agent experience.
  • You define what done looks like. Claude works until it gets there.