What is thinking?

Some tasks need more than a quick answer. Claude can work through a problem before responding, using a feature called extended thinking. In this lesson, we'll look at what thinking is, how it works, and when it actually helps.

Here's the failure mode we're trying to avoid: ask a model a multi-step question, have it answer immediately, and it can skip a step and confidently get it wrong.
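
To make that concrete, here's a small illustration. The question and the numbers are made up for this example and aren't model output; they just show how a shortcut can look right while the step-by-step answer differs. Suppose you drive 60 miles out at 30 mph and 60 miles back at 60 mph. What's your average speed?

```python
# Made-up numbers, chosen only to illustrate the shortcut error.
miles_each_way = 60.0
speed_out, speed_back = 30.0, 60.0  # mph

# The quick answer: average the two speeds.
quick_answer = (speed_out + speed_back) / 2

# The step-by-step answer: total distance divided by total time.
hours_out = miles_each_way / speed_out
hours_back = miles_each_way / speed_back
stepwise_answer = (2 * miles_each_way) / (hours_out + hours_back)

print(quick_answer, stepwise_answer)  # 45.0 40.0
```

The shortcut misses that you spend twice as long at the slower speed. That intermediate step is exactly what gets lost when an answer comes too fast.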

What is extended thinking?

Extended thinking lets Claude reason step by step before producing a final response. When it's enabled, Claude generates internal reasoning tokens (often called a chain of thought) and then delivers the answer. The reasoning doesn't have to stay hidden: set "display": "summarized" and it comes back in the response alongside the final text.
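
Here's a minimal sketch of how you might pull the two apart. It assumes the response content is a list of typed blocks, where thinking blocks carry a thinking field and text blocks carry a text field. The split_reasoning helper is hypothetical, and the sample blocks are hand-written stand-ins rather than real API output.

```python
from types import SimpleNamespace


def split_reasoning(content):
    """Hypothetical helper: return (reasoning, answer) from response blocks."""
    # Assumption: each block has a .type, plus .thinking or .text to match.
    reasoning = [block.thinking for block in content if block.type == "thinking"]
    answer = [block.text for block in content if block.type == "text"]
    return "\n".join(reasoning), "\n".join(answer)


# Hand-written stand-ins for response.content, so this runs without an API call.
sample_content = [
    SimpleNamespace(type="thinking", thinking="17 * 3 = 51, then 51 + 9 = 60."),
    SimpleNamespace(type="text", text="The total is 60."),
]

reasoning, answer = split_reasoning(sample_content)
print("Reasoning:", reasoning)
print("Answer:", answer)
```

Keeping the two separate lets you log the reasoning for debugging while showing users only the answer.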

Adaptive thinking on Claude Opus 5

On Opus 5, thinking is adaptive and on by default. There's no token budget to pick: Claude decides dynamically when to think and how much.

To control how much Claude thinks, use the effort parameter. One gotcha: it goes inside output_config, not at the top level of the request next to the thinking parameter. The levels are:

  • low
  • medium
  • high (the default)
  • xhigh (extra high)
  • max
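
A quick sketch of where effort lives in the request. The build_request helper and its up-front check are hypothetical conveniences, not part of the SDK; the parameter names and levels are the ones from this lesson.

```python
EFFORT_LEVELS = ("low", "medium", "high", "xhigh", "max")


def build_request(prompt, effort="high"):
    """Hypothetical helper: build keyword arguments for client.messages.create."""
    # Catch typos locally instead of sending a bad request.
    if effort not in EFFORT_LEVELS:
        raise ValueError(f"effort must be one of {EFFORT_LEVELS}, got {effort!r}")
    return {
        "model": "claude-opus-5",
        "max_tokens": 16000,
        "thinking": {"type": "adaptive", "display": "summarized"},
        # effort is nested inside output_config, not set at the top level.
        "output_config": {"effort": effort},
        "messages": [{"role": "user", "content": prompt}],
    }


request = build_request("Compare these two options.", effort="xhigh")
print(request["output_config"])  # {'effort': 'xhigh'}
```

You'd then send it with client.messages.create(**request).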

When to use it (and when to skip it)

Extended thinking helps with:

  • Math and multi-step logic
  • Code debugging
  • Regulatory analysis
  • Anything that involves trade-offs or comparing options

Skip it for simple classification, extraction, or boilerplate. On those tasks it adds latency and cost without improving the results.
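
One way to act on this is to route by task type. The sketch below dials effort down for simple tasks rather than switching thinking off entirely. The task labels, the pick_effort helper, and the level assigned to each group are all assumptions for illustration, so tune them against your own workload.

```python
# Hypothetical task labels, grouped along the lines described above.
HARD_TASKS = {"math", "debugging", "regulatory_analysis", "trade_off"}
SIMPLE_TASKS = {"classification", "extraction", "boilerplate"}


def pick_effort(task_type):
    """Hypothetical helper: map a task label to an output_config value."""
    if task_type in SIMPLE_TASKS:
        return {"effort": "low"}  # assumption: minimal thinking is enough here
    if task_type in HARD_TASKS:
        return {"effort": "high"}  # give the model room to reason
    return {"effort": "medium"}  # assumption: middle ground for unknown tasks


print(pick_effort("extraction"))  # {'effort': 'low'}
print(pick_effort("debugging"))  # {'effort': 'high'}
```

The returned dict can be passed straight in as output_config.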

Thinking in action

Let's see it work. Here's the opening request of an agent loop with one weather tool. We'll ask Claude to plan a two-stop road trip out of San Francisco, weighing weather and drive time. That's a real trade-off, the kind of question where thinking earns its keep.

```python
import anthropic

client = anthropic.Anthropic()  # reads ANTHROPIC_API_KEY from the environment

# Tool definition: tells Claude what get_weather does and what input it expects
weather_tool = {
    "name": "get_weather",
    "description": "Get the current weather for a city.",
    "input_schema": {
        "type": "object",
        "properties": {
            "city": {"type": "string", "description": "City name"}
        },
        "required": ["city"],
    },
}

response = client.messages.create(
    model="claude-opus-5",
    max_tokens=16000,
    thinking={"type": "adaptive", "display": "summarized"},  # summarized = return the reasoning text
    output_config={"effort": "high"},  # low | medium | high | xhigh | max
    tools=[weather_tool],
    messages=[
        {
            "role": "user",
            "content": "Plan a road trip out of San Francisco with two stops, "
                       "weighing weather and drive time.",
        }
    ],
)

# Print each content block to see what came back
for block in response.content:
    print(block)
```

When you run this, the response is more interesting than usual. You'll see thinking blocks where Claude works through the trade-offs, followed by tool calls to check each city. Once you run those tool calls and send the results back, Claude finishes with a text block containing the actual recommendation.

The reasoning is visible, and that's the whole point.
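
Getting from the first response to the final recommendation takes a few round trips. Here's a minimal sketch of that loop. The run_agent function, the max_turns cap, and the stubbed get_weather implementation are hypothetical additions; swap the stub for a real weather lookup.

```python
def get_weather(city):
    """Hypothetical stub: replace with a real weather lookup."""
    return f"Placeholder forecast for {city}"


def run_agent(client, tools, prompt, max_turns=10):
    """Hypothetical loop: run tool calls until Claude gives a final answer."""
    messages = [{"role": "user", "content": prompt}]
    for _ in range(max_turns):  # assumed cap, guards against endless loops
        response = client.messages.create(
            model="claude-opus-5",
            max_tokens=16000,
            thinking={"type": "adaptive", "display": "summarized"},
            output_config={"effort": "high"},
            tools=tools,
            messages=messages,
        )
        # Append the assistant turn unchanged, thinking blocks included.
        messages.append({"role": "assistant", "content": response.content})

        # No pending tool calls: return the text blocks as the answer.
        if response.stop_reason != "tool_use":
            return "".join(b.text for b in response.content if b.type == "text")

        # Run each requested call (get_weather is the only tool here) and
        # link every result to its request through tool_use_id.
        results = [
            {
                "type": "tool_result",
                "tool_use_id": block.id,
                "content": get_weather(**block.input),
            }
            for block in response.content
            if block.type == "tool_use"
        ]
        messages.append({"role": "user", "content": results})
    raise RuntimeError("No final answer within max_turns")
```

Call it as run_agent(client, [weather_tool], prompt) with the client and tool defined earlier. Passing the assistant turn back whole keeps the thinking blocks attached to the tool calls they led to.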

Why this matters in production

In a production app, this is the difference between an agent that finds problems one at a time and an agent that connects them. Take a compliance review app: running the auto-review call with adaptive thinking lets the agent reason across report sections, catching things like a wind load spec in section three that conflicts with the material spec elsewhere in the document.
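
Reasoning across sections only works if Claude sees them together. Here's a rough sketch of what such a review request could look like. The build_review_request helper, the prompt wording, the section tags, and the placeholder report text are all assumptions for illustration, not the app's actual code.

```python
def build_review_request(sections):
    """Hypothetical helper: put every report section into one review request."""
    # Label each section (assumed tag format) so findings can cite their source.
    report = "\n\n".join(
        f'<section title="{title}">\n{body}\n</section>'
        for title, body in sections.items()
    )
    # Assumed prompt wording: ask explicitly for cross-section conflicts.
    prompt = (
        "Review this report for compliance issues. "
        "Flag any specs that conflict across sections.\n\n" + report
    )
    return {
        "model": "claude-opus-5",
        "max_tokens": 16000,
        "thinking": {"type": "adaptive", "display": "summarized"},
        "output_config": {"effort": "high"},
        "messages": [{"role": "user", "content": prompt}],
    }


# Placeholder text standing in for a real report.
review_request = build_review_request({
    "Wind loads": "(wind load spec goes here)",
    "Materials": "(material spec goes here)",
})
print(review_request["messages"][0]["content"])
```

Reviewing each section in its own call would hide these conflicts, since no single request would contain both specs.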

Recap

  • Extended thinking gives Claude room to reason before it answers, and you can get that reasoning back in the response.
  • On Opus 5, adaptive thinking is on by default, with no token budget needed. Add "display": "summarized" to the thinking parameter to see the reasoning.
  • Dial the depth with the effort parameter inside output_config: low, medium, high (default), xhigh, or max.
  • Use it for hard, trade-off-heavy problems. Skip it for simple ones, where it just costs latency and tokens.