What is tool use?

Your existing workflows rely on many different technologies: project management software, databases, files. Claude can't check these systems on its own. Instead, it relies on tools, which give it access to external data and actions.

What a tool is

Simply put, a tool is a function you define and expose to Claude. You describe what it does and what inputs it takes, and Claude decides when to call it.

Here's the key thing to internalize: Claude doesn't execute the tools you define. Your code does. The flow looks like this:

  1. Claude requests a tool call.
  2. Your code executes the function.
  3. The result goes back to Claude, and it keeps going.
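
Those three steps can be sketched without any API call at all. This is a minimal illustration, assuming a hypothetical count_open_tickets tool with made-up data and a hardcoded object standing in for Claude's request:

```typescript
// Hypothetical tool: an ordinary function that lives in your code.
function countOpenTickets(project: string): number {
  const openTickets: Record<string, number> = { website: 3 }; // made-up data
  return openTickets[project] ?? 0;
}

// Step 1: Claude only names the tool and its input
// (a hardcoded stand-in for what the API would return).
const toolRequest = { name: "count_open_tickets", input: { project: "website" } };

// Step 2: your code executes the function.
const ticketCount = countOpenTickets(toolRequest.input.project);

// Step 3: the result is turned into text to send back to Claude.
const resultForClaude = String(ticketCount);
console.log(resultForClaude); // prints 3
```

Notice that Claude's side of the exchange is pure data. The only thing that ever touches your systems is the function in step 2.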

How tools are defined

A tool definition is a JSON object with three parts: a name, a description, and an input schema (written in JSON Schema). You pass your definitions to Claude in the request body as a tools array.

The description is what Claude reads to decide whether to call the tool. Write a vague description and you get bad tool use. This is the number one reason agents call the wrong tool or ignore the tools available to them. Be specific.

Here's what a tool definition looks like:

json
{
  "name": "lookup_building_code",
  "description": "Look up a specific building code section by its identifier. Returns the full text of that code section.",
  "input_schema": {
    "type": "object",
    "properties": {
      "section": {
        "type": "string",
        "description": "The building code section to look up"
      }
    },
    "required": ["section"]
  }
}
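
To show where that definition ends up, here's a rough sketch of a request body carrying it in the tools array. The model name and token limit match the ones used later in this lesson; the user message is a made-up placeholder:

```typescript
const lookupTool = {
  name: "lookup_building_code",
  // Vague version to avoid: "Gets code." It says nothing about when to call
  // the tool or what comes back.
  description:
    "Look up a specific building code section by its identifier. Returns the full text of that code section.",
  input_schema: {
    type: "object",
    properties: {
      section: { type: "string", description: "The building code section to look up" },
    },
    required: ["section"],
  },
};

const requestBody = {
  model: "claude-sonnet-5",
  max_tokens: 1024,
  tools: [lookupTool], // one entry per tool Claude may call
  // Placeholder prompt, assumed for illustration.
  messages: [{ role: "user", content: "Review this compliance report." }],
};

// This JSON is what would travel in the request body.
console.log(JSON.stringify(requestBody, null, 2));
```

Only the name, description, and schema are sent. The function's implementation never leaves your application.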

So what happens when we use this? Say we send an agent a compliance report. On the first turn, Claude comes back with stop_reason: "tool_use". That's our signal to run a tool. Here's what that response looks like:

[Image: An API response with stop_reason set to tool_use, containing a tool_use content block that names the tool and the input Claude wants to call it with]
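
As a trimmed-down sketch, the relevant part of such a response might look like this in code. The id, the section identifier, and the text are placeholders, and the other response fields are left out:

```typescript
type TextBlock = { type: "text"; text: string };
type ToolUseBlock = {
  type: "tool_use";
  id: string;
  name: string;
  input: Record<string, string>;
};

// Hand-written stand-in for an API response; all values are placeholders.
const response: { stop_reason: string; content: (TextBlock | ToolUseBlock)[] } = {
  stop_reason: "tool_use",
  content: [
    { type: "text", text: "Let me check that section." },
    {
      type: "tool_use",
      id: "toolu_example",
      name: "lookup_building_code",
      input: { section: "EXAMPLE-101" },
    },
  ],
};

// The content array can mix text and tool_use blocks, so pick out the calls.
const toolCalls = response.content.filter(
  (block): block is ToolUseBlock => block.type === "tool_use",
);

console.log(toolCalls[0].name, toolCalls[0].input.section);
// prints lookup_building_code EXAMPLE-101
```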

Our loop calls lookup_building_code with the input Claude requested, then feeds the output back as a tool result. That's a user message containing a tool_result block tied to the tool call's id:

[Image: A user message containing a tool_result block with the tool_use_id and the looked-up building code text as its content]
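
Building that message takes only a few lines. Here's a minimal sketch, assuming a hypothetical lookupBuildingCode function that returns placeholder text and a made-up call id:

```typescript
type ToolCall = { id: string; input: { section: string } };

// Hypothetical implementation; a real one would query your code database.
function lookupBuildingCode(section: string): string {
  return `Placeholder text for section ${section}.`;
}

// Run the tool and wrap its output in a user message.
function toToolResultMessage(call: ToolCall) {
  return {
    role: "user",
    content: [
      {
        type: "tool_result",
        tool_use_id: call.id, // must match the id of the tool_use block
        content: lookupBuildingCode(call.input.section),
      },
    ],
  };
}

const resultMessage = toToolResultMessage({
  id: "toolu_example", // placeholder id
  input: { section: "EXAMPLE-101" },
});

console.log(resultMessage.content[0].content);
// prints Placeholder text for section EXAMPLE-101.
```

The tool_use_id is what lets Claude match each result to the call that asked for it.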

Claude picks up from that result and keeps going. We keep running tools and returning results until it has what it needs.

Multiple tools: letting Claude pick

One tool is useful, but the interesting part is giving Claude multiple tools and watching it pick which one to use, in what order.

Picture this scenario: you're packing for a three-day trip to Denver, and you want both today's weather and the forecast for the next few days. So we declare two tools instead of one:

typescript
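// Anthropic is the SDK's default export: import Anthropic from "@anthropic-ai/sdk"
const tools: Anthropic.Tool[] = [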
  {
    name: "get_weather",
    description: "Get today's current weather for a city.",
    input_schema: {
      type: "object",
      properties: {
        city: { type: "string", description: "The city to check" }
      },
      required: ["city"]
    }
  },
  {
    name: "get_forecast",
    description: "Get the weather forecast for the next few days for a city.",
    input_schema: {
      type: "object",
      properties: {
        city: { type: "string", description: "The city to check" }
      },
      required: ["city"]
    }
  }
];

The loop is identical to the agent loops we've already seen. The only new piece is a runTool function that dispatches on the tool name with a switch statement; this is where your code actually runs. The example also includes two hardcoded lookups and the opening message so you can run it, and it uses the client from "Your first API call":

typescript
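// Uses client and the Anthropic import ("@anthropic-ai/sdk") from "Your first API call".

// Two hardcoded lookups. In a real app, these would call a weather service.
const getWeather = (city: string) => `${city} today: 34F, snow flurries`;
const getForecast = (city: string) => `${city}, next three days: 38F, 45F, and 52F, sunny`;

const messages: Anthropic.MessageParam[] = [
  {
    role: "user",
    content:
      "I'm packing for a three-day trip to Denver. What's the weather today and over the next few days?",
  },
];

// Map the tool name Claude asked for to the function that implements it
function runTool(name: string, input: Record<string, string>): string {
  switch (name) {
    case "get_weather":
      return getWeather(input.city);
    case "get_forecast":
      return getForecast(input.city);
    default:
      // Always return text, so every tool call gets a result
      return `Unknown tool: ${name}`;
  }
}

while (true) {
  const response = await client.messages.create({
    model: "claude-sonnet-5",
    max_tokens: 1024,
    messages,
    tools,
  });

  if (response.stop_reason !== "tool_use") {
    // No more tool calls: print Claude's answer and stop
    for (const block of response.content) {
      if (block.type === "text") console.log(block.text);
    }
    break;
  }

  // Keep Claude's tool_use blocks in the history so the results can refer to them
  messages.push({ role: "assistant", content: response.content });

  // Run every requested tool and build one tool_result block per call
  const toolResults = response.content
    .filter((block): block is Anthropic.ToolUseBlock => block.type === "tool_use")
    .map((block): Anthropic.ToolResultBlockParam => ({
      type: "tool_result",
      tool_use_id: block.id,
      content: runTool(block.name, block.input as Record<string, string>),
    }));

  messages.push({ role: "user", content: toolResults });
}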

And that's the whole pattern. Want a third tool? Add it to the array, add a case to the switch, and you're done.
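
For instance, here's a small sketch of that change, assuming a hypothetical get_air_quality tool with a hardcoded answer. The shared cityInput schema is just a convenience added here, and the loop itself is left out because it doesn't change:

```typescript
// All three tools take the same input, so they share one schema here.
const cityInput = {
  type: "object",
  properties: { city: { type: "string", description: "The city to check" } },
  required: ["city"],
};

const getWeather = (city: string) => `${city} today: 34F, snow flurries`;
const getForecast = (city: string) => `${city}, next three days: 38F, 45F, and 52F, sunny`;
// Hypothetical third lookup with a hardcoded answer.
const getAirQuality = (city: string) => `${city} air quality: good`;

const tools = [
  { name: "get_weather", description: "Get today's current weather for a city.", input_schema: cityInput },
  { name: "get_forecast", description: "Get the weather forecast for the next few days for a city.", input_schema: cityInput },
  // Change 1: a new entry in the array.
  { name: "get_air_quality", description: "Get today's air quality rating for a city.", input_schema: cityInput },
];

function runTool(name: string, input: { city: string }): string {
  switch (name) {
    case "get_weather":
      return getWeather(input.city);
    case "get_forecast":
      return getForecast(input.city);
    // Change 2: a new case in the switch.
    case "get_air_quality":
      return getAirQuality(input.city);
    default:
      return `Unknown tool: ${name}`;
  }
}

console.log(runTool("get_air_quality", { city: "Denver" }));
// prints Denver air quality: good
```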

Run the two-tool loop, and you'll see Claude call get_weather and get_forecast, sometimes in the same turn and sometimes one after the other. Then it answers along these lines: pack layers, expect snow flurries today, and warmer weather over the next three days.

Now notice how Claude chose. It read the descriptions, mapped your prompt to "today's weather" and "the next few days," and picked the right tool for each. That's why your tool descriptions really matter.
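
It's also worth seeing why the loop doesn't care whether the two calls arrive together or separately. This sketch replays hand-written turns instead of calling the API; the replay helper, the ids, and the scripted turns are all assumptions for illustration:

```typescript
type ToolUse = { type: "tool_use"; id: string; name: string; input: { city: string } };
type Block = { type: "text"; text: string } | ToolUse;
type Turn = { stop_reason: "tool_use" | "end_turn"; content: Block[] };

// Stub dispatcher: the output text doesn't matter for this sketch.
const runTool = (name: string, input: { city: string }) => `${name} for ${input.city}`;

// Hypothetical helper: walks scripted turns and records which tool_use_ids
// each user message would answer.
function replay(turns: Turn[]): string[][] {
  const batches: string[][] = [];
  for (const turn of turns) {
    if (turn.stop_reason !== "tool_use") break;
    const results = turn.content
      .filter((block): block is ToolUse => block.type === "tool_use")
      .map((block) => ({
        type: "tool_result",
        tool_use_id: block.id,
        content: runTool(block.name, block.input),
      }));
    batches.push(results.map((result) => result.tool_use_id));
  }
  return batches;
}

const weatherCall: ToolUse = { type: "tool_use", id: "call_1", name: "get_weather", input: { city: "Denver" } };
const forecastCall: ToolUse = { type: "tool_use", id: "call_2", name: "get_forecast", input: { city: "Denver" } };
const done: Turn = { stop_reason: "end_turn", content: [{ type: "text", text: "Pack layers." }] };

const sameTurn = replay([{ stop_reason: "tool_use", content: [weatherCall, forecastCall] }, done]);
const separateTurns = replay([
  { stop_reason: "tool_use", content: [weatherCall] },
  { stop_reason: "tool_use", content: [forecastCall] },
  done,
]);

console.log(JSON.stringify(sameTurn)); // prints [["call_1","call_2"]]
console.log(JSON.stringify(separateTurns)); // prints [["call_1"],["call_2"]]
```

Filtering and mapping over every block, rather than grabbing the first one, is what makes both cases work: calls made in the same turn get their results back together in one user message.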

The tool runner: skip the boilerplate

You've probably already spotted two red flags with what we just wrote:

  • That's a lot of code for two simple lookups.
  • In a real codebase, you don't want to handwrite JSON schemas for every function you have. It's like writing your code twice.

That's where the tool runner comes in. It ships in beta in the Claude SDKs: TypeScript, Python, Ruby, C#, Go, Java, and PHP. You define each tool once, and the runner handles the entire tool use / tool result loop internally.

In TypeScript, the runner's recommended helper, betaZodTool(), describes each tool with a short schema written in Zod, a TypeScript library for declaring and validating the shape of data. The helper needs Zod 3.25.0 or later, which a fresh install gets you:

bash
npm install zod

Your code shrinks down to: describe the tool, send the prompt, wait for the result. Here's the same two-tool weather demo wired through the tool runner:

typescript
import { betaZodTool } from "@anthropic-ai/sdk/helpers/beta/zod";
import { z } from "zod";

// Reuses client, getWeather, and getForecast from the previous example.
// Wrap the same two lookups we ran by hand, each with a short Zod schema
const weatherTool = betaZodTool({
  name: "get_weather",
  description: "Get today's current weather for a city.",
  inputSchema: z.object({
    city: z.string().describe("The city to check"),
  }),
  run: async ({ city }) => getWeather(city),
});

const forecastTool = betaZodTool({
  name: "get_forecast",
  description: "Get the weather forecast for the next few days for a city.",
  inputSchema: z.object({
    city: z.string().describe("The city to check"),
  }),
  run: async ({ city }) => getForecast(city),
});

const runner = client.beta.messages.toolRunner({
  model: "claude-sonnet-5",
  max_tokens: 1024,
  messages: [
    {
      role: "user",
      content:
        "I'm packing for a three-day trip to Denver. What's the weather today and over the next few days?",
    },
  ],
  tools: [weatherTool, forecastTool],
});

// Await the runner to get the final message after all the tool ping-pong has settled
const finalMessage = await runner;
for (const block of finalMessage.content) {
  if (block.type === "text") console.log(block.text);
}

Same scenario, a fraction of the code:

  • No while loop, no stop_reason check, no dispatch switch, no manually pushing tool results back into messages. The runner handles all of that.
  • No handwritten JSON schemas, just a short Zod schema per tool, which also validates the input Claude sends.
  • Each run function wraps the same lookup we ran by hand a minute ago.
  • Awaiting the runner returns the final assistant message once everything has settled.

Run it, and you get the same answer.
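
If you're curious what kind of work gets taken off your plate, here's a rough, dependency-free sketch of the idea. It is not the SDK's implementation: defineTool, parseCity, and runTools are hypothetical names, a hand-written check stands in for Zod, and a scripted function stands in for the API:

```typescript
type Block =
  | { type: "text"; text: string }
  | { type: "tool_use"; id: string; name: string; input: unknown };
type Reply = { stop_reason: "tool_use" | "end_turn"; content: Block[] };
type Message = { role: "user" | "assistant"; content: unknown };
type LocalTool = { name: string; run: (input: unknown) => string };
type ToolResult = { type: "tool_result"; tool_use_id: string; content: string; is_error?: boolean };

// Hypothetical helper: pairs an input check with the function it protects.
function defineTool<T>(name: string, parse: (input: unknown) => T, run: (input: T) => string): LocalTool {
  return { name, run: (input) => run(parse(input)) };
}

// Hand-written validation, standing in for a Zod schema.
function parseCity(input: unknown): { city: string } {
  const city = (input as { city?: unknown } | null)?.city;
  if (typeof city !== "string") throw new Error("city must be a string");
  return { city };
}

// Hypothetical loop: call the model, run tools, repeat until it stops asking.
function runTools(callModel: (messages: Message[]) => Reply, tools: LocalTool[], messages: Message[]): Reply {
  while (true) {
    const reply = callModel(messages);
    messages.push({ role: "assistant", content: reply.content });
    if (reply.stop_reason !== "tool_use") return reply;

    const results: ToolResult[] = [];
    for (const block of reply.content) {
      if (block.type !== "tool_use") continue;
      try {
        const tool = tools.find((t) => t.name === block.name);
        if (!tool) throw new Error(`Unknown tool: ${block.name}`);
        results.push({ type: "tool_result", tool_use_id: block.id, content: tool.run(block.input) });
      } catch (err) {
        // Report failures as results so the model can react to them.
        const text = err instanceof Error ? err.message : String(err);
        results.push({ type: "tool_result", tool_use_id: block.id, content: text, is_error: true });
      }
    }
    messages.push({ role: "user", content: results });
  }
}

const weatherTool = defineTool("get_weather", parseCity, ({ city }) => `${city} today: 34F, snow flurries`);

// Scripted replies standing in for the API.
const scripted: Reply[] = [
  { stop_reason: "tool_use", content: [{ type: "tool_use", id: "call_1", name: "get_weather", input: { city: "Denver" } }] },
  { stop_reason: "end_turn", content: [{ type: "text", text: "Pack layers." }] },
];
let nextReply = 0;

const transcript: Message[] = [{ role: "user", content: "What's the weather in Denver?" }];
const finalReply = runTools(() => scripted[nextReply++], [weatherTool], transcript);
console.log(finalReply.stop_reason, transcript.length); // prints end_turn 4
```

Because each tool carries its own run function, the switch statement disappears: the loop just finds the tool by name.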

Real tools wrap your existing code

In real life, your tools wouldn't be hardcoded weather data. They'd wrap actual functions you already have in your application.

Take a compliance review agent: its tools are thin wrappers around lookup_building_code and search_building_code functions that already exist in the codebase. With the tool runner, you wrap each of those functions in a short tool definition with its own Zod schema, and the agent cites specific code sections in every finding it writes:

[Image: A compliance review app showing a structural report alongside agent findings, each flagged item citing the specific building code section it checked]
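
To give a feel for how thin those wrappers can be, here's a minimal sketch. The signatures of lookup_building_code and search_building_code, the sample sections, and the runLookup and runSearch names are all assumptions:

```typescript
type CodeSection = { id: string; text: string };

// Placeholder data standing in for a real building code database.
const sections: CodeSection[] = [
  { id: "EXAMPLE-101", text: "Placeholder text about stair width." },
  { id: "EXAMPLE-202", text: "Placeholder text about handrail height." },
];

// Stand-ins for functions that already exist in the app (signatures assumed).
function lookup_building_code(id: string): CodeSection | undefined {
  return sections.find((s) => s.id === id);
}

function search_building_code(query: string): CodeSection[] {
  return sections.filter((s) => s.text.toLowerCase().includes(query.toLowerCase()));
}

// Hypothetical wrappers: unpack the tool input, call the existing function,
// and return text that includes the section id so Claude can cite it.
const runLookup = ({ section }: { section: string }): string => {
  const found = lookup_building_code(section);
  return found ? `${found.id}: ${found.text}` : `No section found for ${section}.`;
};

const runSearch = ({ query }: { query: string }): string => {
  const hits = search_building_code(query);
  return hits.length > 0 ? hits.map((s) => `${s.id}: ${s.text}`).join("\n") : `No matches for ${query}.`;
};

console.log(runSearch({ query: "handrail" }));
// prints EXAMPLE-202: Placeholder text about handrail height.
```

Each wrapper would then slot into betaZodTool() the same way the weather lookups did, for example run: async (input) => runLookup(input), alongside a Zod schema for its input.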

Recap

  • Tools give Claude access to your systems. A tool is a function you define and expose; Claude decides when to call it, and your code executes it.
  • Tool definitions are JSON objects with a name, a description, and an input schema, passed in the request as a tools array.
  • Write specific descriptions. Vague descriptions are the number one reason agents misfire.
  • stop_reason: "tool_use" is your signal to run the tool and feed the result back as a tool result.
  • For multiple tools, dispatch on the tool name. Adding a tool means adding to the array and adding a case.
  • The SDK's tool runner (available in beta across the Claude SDKs) handles the whole loop, and in TypeScript each tool is a short definition with a Zod schema.
  • You can run the loop yourself or delegate it to the tool runner. At the far end of that spectrum, managed agents delegate the whole agent to Anthropic.