Your first API call

Lesson 2 · 5 min

Saying hi to Claude might warm your heart, but it's not very useful. In this lesson we'll send Claude something real and get useful feedback back, in about 20 lines of code.

Get set up

First, grab an API key from the Claude Console at platform.claude.com. New accounts get a small amount of free credit to test the API; once that runs out, you can add more in the same place.

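Store the key in a .env.local file as ANTHROPIC_API_KEY, the variable the SDK looks for by default, and add that file to .gitignore so it stays out of version control. Hardcoding keys in source files is how they end up leaked on GitHub, so keep them in environment files instead. The SDK reads the process environment rather than the file itself, so load the file when you run your script (for example, with Node's --env-file=.env.local flag).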
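A missing key is an easy first mistake, so it can help to fail early with a clear message. Here's a minimal sketch of such a check, assuming .env.local has already been loaded into the environment. The requireEnv helper is hypothetical and not part of the SDK.

```typescript
// Hypothetical helper (not part of the SDK): returns a required setting,
// or throws if it is missing or blank.
function requireEnv(
  env: Record<string, string | undefined>,
  key: string,
): string {
  const value = env[key]?.trim();
  if (!value) {
    throw new Error(`Missing ${key}. Add it to .env.local and load that file.`);
  }
  return value;
}
```

In a Node script you might call requireEnv(process.env, "ANTHROPIC_API_KEY") once at startup. Passing the environment in as an argument keeps the helper easy to test with a plain object.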

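Next, install the SDK (the examples in this lesson use top-level await, so also set "type": "module" in your package.json):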

npm install @anthropic-ai/sdk

The anatomy of a request

Every request in this lesson goes through the messages.create method. You specify three required things:

  • A model: which Claude model handles the request
  • A max tokens limit: a cap on how many tokens the response can contain
  • A list of messages: objects with a role (user or assistant) and content, ordered like the turns of a chat with Claude

Here's what that looks like in its most basic form:

typescript
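import Anthropic from "@anthropic-ai/sdk";

// Reads the API key from the ANTHROPIC_API_KEY environment variable.
const client = new Anthropic();

const msg = await client.messages.create({
  model: "claude-sonnet-5", // which model handles the request
  max_tokens: 2048, // cap on the response length, in tokens
  messages: [{
    role: "user",
    content: "Hello, Claude",
  }],
});

console.log(msg.content);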
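That request has a single user message, but the list can hold a whole conversation. The API doesn't remember earlier calls, so a follow-up request resends the previous turns. Here's a small sketch of one way to build that list; the Turn type, the addTurn helper, and the sample text are hypothetical, and content is simplified to a plain string.

```typescript
// Simplified, hypothetical message shape: a role plus plain-string content.
type Turn = { role: "user" | "assistant"; content: string };

// Hypothetical helper: returns a new list with Claude's last reply and the
// user's follow-up appended, leaving the original list untouched.
function addTurn(turns: Turn[], reply: string, followUp: string): Turn[] {
  return [
    ...turns,
    { role: "assistant", content: reply },
    { role: "user", content: followUp },
  ];
}

const firstTurn: Turn[] = [{ role: "user", content: "Hello, Claude" }];

// The reply text here is a made-up placeholder, not real model output.
const secondTurn = addTurn(firstTurn, "Hi! How can I help?", "Can you review some code?");

console.log(secondTurn.map((turn) => turn.role).join(" -> ")); // user -> assistant -> user
```

You would then pass secondTurn as the messages value in the next messages.create call.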

A real example: reviewing buggy code

Let's give Claude something a little more interesting than "hello." We'll point it at some buggy code and ask for a review. Here's the whole thing in one file, about 20 lines of code:

typescript
import Anthropic from "@anthropic-ai/sdk";

const client = new Anthropic();

// The bug: add() subtracts instead of adding.
const buggyCode = `
function add(a, b) {
  return a - b;
}
`;

const response = await client.messages.create({
  model: "claude-sonnet-5",
  max_tokens: 2048,
  // The system prompt sets the reviewer's persona and output format.
  system: "You are a terse senior code reviewer. Give feedback in one paragraph.",
  messages: [
    { role: "user", content: `Review this code:\n${buggyCode}` },
  ],
});

// The response is an array of blocks; print only the text ones.
for (const block of response.content) {
  if (block.type === "text") {
    console.log(block.text);
  }
}

Two things to notice here:

  1. The system prompt is where you shape the persona. I want a terse senior reviewer, not a chatty one, so I just say that.
  2. response.content is an array of blocks, not a string. A basic text reply usually has just one block of type text, but Claude can return several (text, tool calls, thinking), so we always loop and check the type.

Run it, and Claude spots that add is subtracting and tells you in one paragraph. That's it. That's the whole API call.
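Since that loop shows up in almost every script, you may want to pull it into a helper. This sketch collects the text from a mixed set of blocks and also flags a reply that hit the token limit, which the API reports as a stop_reason of "max_tokens". The readReply helper is hypothetical, the types are simplified stand-ins for the SDK's own, and the sample reply is made up.

```typescript
// Simplified stand-ins for the SDK's types; real replies have more fields
// and more block types.
type Block =
  | { type: "text"; text: string }
  | { type: "thinking"; thinking: string }
  | { type: "tool_use"; id: string; name: string; input: unknown };

type Reply = { content: Block[]; stop_reason: string | null };

// Hypothetical helper: joins all text blocks and reports truncation.
function readReply(reply: Reply): { text: string; truncated: boolean } {
  const parts: string[] = [];
  for (const block of reply.content) {
    // Checking the type narrows the block, so block.text is safe to read.
    if (block.type === "text") {
      parts.push(block.text);
    }
  }
  return {
    text: parts.join("\n"),
    // "max_tokens" means the reply was cut off by the limit you set.
    truncated: reply.stop_reason === "max_tokens",
  };
}

// Made-up sample reply, not real model output.
const sampleReply: Reply = {
  content: [
    { type: "thinking", thinking: "The operator looks wrong." },
    { type: "text", text: "add() subtracts; use a + b." },
  ],
  stop_reason: "end_turn",
};

console.log(readReply(sampleReply).text); // add() subtracts; use a + b.
```

The sample also shows why reading content[0] directly is fragile: here the first block isn't text at all.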

From script to product

In a real product, this same messages.create call can power something like a summarize endpoint. Pull a meeting transcript out of the database, hand it to Claude with a system prompt that says "extract insights and risks," save the result back to the same row, and return it to the UI. It's the same call, just wrapped in a route handler.
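Here's a rough sketch of those four steps, kept independent of any particular web framework or database. The MeetingStore interface, the CreateMessage type, summarizeMeeting, and the status codes are all assumptions for illustration; only the request shape comes from this lesson.

```typescript
// Hypothetical database interface; swap in your own queries.
interface MeetingStore {
  getTranscript(id: string): Promise<string | undefined>;
  saveSummary(id: string, summary: string): Promise<void>;
}

// Simplified stand-in for the signature of client.messages.create.
type CreateMessage = (params: {
  model: string;
  max_tokens: number;
  system: string;
  messages: { role: "user"; content: string }[];
}) => Promise<{ content: { type: string; text?: string }[] }>;

// Hypothetical handler logic: returns a status and body for the route to send.
async function summarizeMeeting(
  id: string,
  store: MeetingStore,
  createMessage: CreateMessage,
): Promise<{ status: number; body: { summary?: string; error?: string } }> {
  // 1. Pull the transcript out of the database.
  const transcript = await store.getTranscript(id);
  if (transcript === undefined) {
    return { status: 404, body: { error: "Meeting not found" } };
  }

  // 2. Hand it to Claude with a system prompt.
  const reply = await createMessage({
    model: "claude-sonnet-5",
    max_tokens: 2048,
    system: "Extract insights and risks.",
    messages: [{ role: "user", content: transcript }],
  });

  // Keep only the text blocks and join them into one string.
  const summary = reply.content
    .filter((block) => block.type === "text")
    .map((block) => block.text ?? "")
    .join("\n");

  // 3. Save the result, then 4. return it to the UI.
  await store.saveSummary(id, summary);
  return { status: 200, body: { summary } };
}
```

In your route you could pass (params) => client.messages.create(params) as the last argument. Injecting the call this way lets you test the handler with a fake reply instead of spending credit.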

Recap

  • Your first API call is a call to messages.create with a model, a token limit, and messages.
  • Store your API key in a .env.local file, and list that file in .gitignore to keep it out of version control.
  • Add a system prompt to shape Claude's behavior.
  • The response content is an array of blocks, so loop over it and check each block's type.
  • From here, everything builds on this pattern.